Make AI agents your unfair advantage

With Claude, you can build AI agents that plan, act, and collaborate more effectively.

Get superior reasoning and human-quality responses.

Leading model for AI agents

Claude is more advanced than other AI agents in AI agent scenarios from customer support to coding.

AI agents with a human touch

Claude’s conversational style enables true collaboration between AI agents and the people who use them.

Integrate Claude’s powerful AI capabilities into your apps and deliver production-grade agents faster.

Existing prompt

Classify all customer support tickets into the most relevant category. Here is the list of categories to choose from: {{CATEGORY_LIST}} Here is the content of the support ticket: {{TICKET_CONTENT}}

What would you like to improve?

Please include a rationale for the classification.

Improved prompt

You are an AI assistant specialized in classifying customer support tickets. Your task is to analyze the content of a given ticket and assign it to the most appropriate category from a predefined list. You will also provide reasoning for your classification decision.

First, let’s review the available categories:

<category_list>
{{CATEGORY_LIST}}
</category_list>

Now, here is the content of the support ticket you need to classify:

<ticket_content>
{{TICKET_CONTENT}}
</ticket_content>

Please follow these steps to complete the task:
– Carefully read and analyze the ticket content.
– Consider how the content relates to each of the available categories.
– Choose the most appropriate category for the ticket.
– Provide a detailed explanation of your reasoning process.

Use the following structure for your response:
<classification_analysis>
In this section, break down your thought process:
– Quote the most relevant parts of the ticket content.
– List each category and note how it relates to the ticket content.
– For each category, provide arguments for and against classifying the ticket into that category.
– Rank the top 3 most likely categories.
</classification_analysis>

<classification>
<category>Your chosen category goes here</category>
<reasoning>A concise summary of your reasoning for choosing this category</reasoning>
</classification>

Remember to be thorough in your analysis and clear in your explanation. Your goal is to provide an accurate classification with well-supported reasoning.
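A prompt like this one needs a little code on each side of the model call: something to fill in the {{CATEGORY_LIST}} and {{TICKET_CONTENT}} placeholders, and something to read the category and reasoning back out of the tagged response. Here is a minimal sketch, assuming the model replies in the structure the prompt requests. The placeholder and tag names come from the prompt. The function names, the sample categories and ticket, the shortened template, and the hand-written sample response are all hypothetical, and the model call itself is left out.

```python
import re

# Shortened stand-in for the full prompt (assumption: for illustration only).
TEMPLATE = """<category_list>
{{CATEGORY_LIST}}
</category_list>

<ticket_content>
{{TICKET_CONTENT}}
</ticket_content>"""


def fill_prompt(template, categories, ticket):
    """Hypothetical helper: substitute both placeholders in a single pass."""
    values = {
        "CATEGORY_LIST": "\n".join(categories),
        "TICKET_CONTENT": ticket,
    }
    # One pass means placeholder-like text inside a value is not expanded again.
    pattern = r"\{\{(CATEGORY_LIST|TICKET_CONTENT)\}\}"
    return re.sub(pattern, lambda m: values[m.group(1)], template)


def extract_tag(text, tag):
    """Hypothetical helper: return the trimmed text inside the first tag pair."""
    match = re.search(rf"<{tag}>(.*?)</{tag}>", text, re.DOTALL)
    if match is None:
        raise ValueError(f"missing <{tag}> block")
    return match.group(1).strip()


def parse_classification(response, categories):
    """Hypothetical helper: return (category, reasoning) from a model response."""
    # Look only inside the final classification block, skipping the analysis.
    block = extract_tag(response, "classification")
    category = extract_tag(block, "category")
    # Reject any label that is not in the list the model was given.
    if category not in categories:
        raise ValueError(f"unknown category: {category}")
    return category, extract_tag(block, "reasoning")


# Hypothetical inputs.
categories = ["Billing", "Technical issue", "Account access"]
prompt = fill_prompt(TEMPLATE, categories, "I was charged twice this month.")

# Hand-written sample in the requested format, not real model output.
sample_response = """<classification_analysis>
The ticket mentions a duplicate charge.
</classification_analysis>

<classification>
<category>Billing</category>
<reasoning>The customer reports a duplicate charge.</reasoning>
</classification>"""

category, reasoning = parse_classification(sample_response, categories)
```

Because the analysis and the final answer sit in separate tags, an app can route the ticket on the category alone and keep the reasoning for a human reviewer.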

Deliver more effective AI agents

  • Build agents and workflows with our API
  • Test and refine prompts in the Workbench
  • Build frontier capabilities into your agents
  • Empower any developer to build AI agents

Collaborate with Claude on coding tasks

Claude Code is an agentic coding tool that lets developers work with Claude directly from their terminal, delegating tasks that range from code migrations to bug fixes.

  • “You can just throw Claude Fable 5.2 at new, ambiguous systems it has never seen before, and it will figure out how to actually work within them. It’s almost like an incident commander that can send out faster models to get quick signals and coordinate, which removes that burden from me as an operator.”

  • “The model is in my head. It understands the intent behind every prompt I’ve given it. I haven’t had to say ‘No, I meant…’ a single time. Projects we’ve been pushing along with other models for weeks got finished and approved by our teammates in a few days with Claude Fable 5.2, and the humans reviewing its code had less to say.”

  • “I had Claude Fable 5.2 run a 10–12 hour security audit. It sent out about 170 reviewer agents and came back with a write-up, fix pull requests and a policy proposal. It works until the job is actually complete instead of stopping at a plausible checkpoint. Its self-correction and honesty about gaps impressed me. At high effort, I’d use this over what I run today for long unattended audits and doc-heavy work.”

  • “An example of a long, multi-step task we’d give Claude Opus 5.6 is a credit committee review. In one of our eval tasks, from a one-line prompt, Opus 5.6 read a loan’s full amendment chain, including an amendment filed only as an exhibit. It caught where the company’s filings disagreed with the credit agreement, details Opus 5.5 missed.”