Accelerate code modernization with Claude Code

Claude Code helps leading enterprises modernize legacy codebases, supporting migrations at scale while keeping business logic intact.

The agentic modernization tool for enterprise legacy systems

Claude Code combines AI code generation with deep codebase understanding and enterprise-grade security to transform how organizations approach code modernization.

Agentic transformation

Claude Code maps dependencies and helps plan incremental refactoring strategies while keeping humans in the loop.
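
To see how a dependency map can drive incremental refactoring, here is a minimal sketch that orders modules so each one is migrated only after the modules it depends on, with a human approval gate between batches. It illustrates the general technique (a topological sort), not how Claude Code works internally. The module names and both helper functions are hypothetical, and Python 3.9+ is assumed for graphlib.

```python
from graphlib import TopologicalSorter

# Hypothetical dependency map: module -> modules it depends on.
DEPENDENCIES = {
    "billing": {"tax", "db"},
    "reports": {"db"},
    "tax": {"db"},
    "db": set(),
}


def migration_batches(deps):
    """Group modules so every dependency lands in an earlier batch (hypothetical helper)."""
    sorter = TopologicalSorter(deps)
    sorter.prepare()  # raises graphlib.CycleError if the modules form a cycle
    batches = []
    while sorter.is_active():
        batch = sorted(sorter.get_ready())  # modules whose dependencies are all done
        batches.append(batch)
        sorter.done(*batch)
    return batches


def approved_batches(batches, approve):
    """Yield batches until a reviewer declines one (hypothetical human gate)."""
    for batch in batches:
        if not approve(batch):
            break
        yield batch


print(migration_batches(DEPENDENCIES))  # [['db'], ['reports', 'tax'], ['billing']]
```

Modules in the same batch do not depend on each other, so they can be refactored in parallel. A dependency cycle has to be broken before any such ordering exists.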

Made for enterprise

Integrate with existing CI/CD pipelines, version control systems, and development workflows while ensuring enterprise-grade security and compliance.

Proven methodologies

Accelerate time-to-value with proven approaches to modernization, refactoring, and technical debt reduction.

Using Claude Code for code modernization

Claude Code transforms every stage of your modernization journey, and our ecosystem partners provide comprehensive solutions that shorten time-to-value even further. Here's how teams are using Claude Code to eliminate technical debt faster.

Legacy system analysis

Generate dependency graphs, identify dead code, and prioritize refactoring based on code complexity metrics and business impact.
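
One way to picture this kind of analysis is the sketch below: functions unreachable from any entry point are flagged as dead code candidates, and the rest are ranked by complexity times business impact. The call graph, the scores, the scoring formula, and the helper names are all hypothetical assumptions for illustration, not Claude Code's own method.

```python
# Hypothetical call graph: function -> functions it calls.
CALL_GRAPH = {
    "main": ["load_orders", "post_invoice"],
    "load_orders": ["parse_row"],
    "post_invoice": ["parse_row"],
    "parse_row": [],
    "old_export": ["parse_row"],
}

# Hypothetical scores: function -> (complexity, business impact from 1 to 5).
METRICS = {
    "main": (2, 3),
    "load_orders": (8, 2),
    "post_invoice": (15, 5),
    "parse_row": (6, 4),
    "old_export": (20, 1),
}


def reachable(graph, entry_points):
    """Return every function reachable from the entry points (iterative DFS)."""
    seen, stack = set(), list(entry_points)
    while stack:
        name = stack.pop()
        if name not in seen:
            seen.add(name)
            stack.extend(graph.get(name, []))
    return seen


def analyze(graph, metrics, entry_points):
    """Return (dead code candidates, live functions by descending priority)."""
    live = reachable(graph, entry_points)
    dead = sorted(set(graph) - live)
    # Assumed priority formula: complexity multiplied by business impact.
    ranked = sorted(live, key=lambda f: metrics[f][0] * metrics[f][1], reverse=True)
    return dead, ranked


dead, ranked = analyze(CALL_GRAPH, METRICS, ["main"])
print(dead)    # ['old_export']
print(ranked)  # ['post_invoice', 'parse_row', 'load_orders', 'main']
```

A static call graph can miss calls made through reflection or external schedulers, so unreachable functions are candidates for review rather than automatic deletion.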

Systematic transformation

Transform legacy codebases systematically without disrupting business continuity. Claude Code preserves critical business logic while migrating code to current frameworks.
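
A common way to check that business logic survives a rewrite is a parallel run: callers keep receiving the legacy result while the new version runs alongside it and any differences are recorded. The following is a minimal sketch of that pattern, not a description of Claude Code's approach. The discount rule and all function names are hypothetical, and both versions are assumed to be free of side effects.

```python
def legacy_discount(total_cents, is_member):
    """Hypothetical legacy rule: members get 10% off from 10,000 cents, else 5%."""
    discount = 0
    if is_member:
        if total_cents >= 10000:
            discount = total_cents // 10
        else:
            discount = total_cents // 20
    return discount


def modern_discount(total_cents, is_member):
    """Hypothetical refactor that is intended to behave identically."""
    if not is_member:
        return 0
    divisor = 10 if total_cents >= 10000 else 20
    return total_cents // divisor


def parallel_run(legacy, modern, mismatches):
    """Wrap two side-effect-free versions; serve legacy, log disagreements."""
    def call(*args):
        expected = legacy(*args)
        try:
            actual = modern(*args)
        except Exception as exc:  # a crash in the new code must not reach callers
            actual = exc
        if actual != expected:
            mismatches.append((args, expected, actual))
        return expected
    return call


mismatches = []
discount = parallel_run(legacy_discount, modern_discount, mismatches)
for total in (0, 9999, 10000, 25000):  # includes both sides of the threshold
    for member in (True, False):
        discount(total, member)
print(mismatches)  # []
```

Once the mismatch log stays empty on representative traffic, callers can be switched to the new version.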

Automated testing and validation

Claude Code can create unit tests for refactored code, identify gaps in test coverage, and help write regression tests.
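
As a rough illustration of spotting missing test coverage, this sketch lists top-level functions that no test calls by name. It is a simple static heuristic, not Claude Code's method. The sample source, the sample tests, and the helper name are hypothetical.

```python
import ast

# Hypothetical module and test file, held as strings for a self-contained example.
SOURCE = """
def parse_row(line): ...
def post_invoice(order): ...
def apply_tax(amount): ...
"""
TESTS = """
def test_parse_row():
    assert parse_row("a,b") == ["a", "b"]
"""


def untested_functions(source, tests):
    """Return top-level functions in source that tests never call by name."""
    defined = {
        node.name
        for node in ast.parse(source).body
        if isinstance(node, ast.FunctionDef)
    }
    called = set()
    for node in ast.walk(ast.parse(tests)):
        if isinstance(node, ast.Call):
            if isinstance(node.func, ast.Name):         # direct call: f(...)
                called.add(node.func.id)
            elif isinstance(node.func, ast.Attribute):  # qualified call: mod.f(...)
                called.add(node.func.attr)
    return sorted(defined - called)


print(untested_functions(SOURCE, TESTS))  # ['apply_tax', 'post_invoice']
```

The heuristic ignores indirect calls and says nothing about branches, so a runtime coverage tool gives a more precise picture.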

Security and compliance updates

Identify and patch vulnerabilities while maintaining regulatory compliance patterns embedded in legacy systems.
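
For a concrete sense of patching a flaw without disturbing a compliance pattern, the sketch below replaces a query open to SQL injection with a parameterized one while leaving the audit trail unchanged. The table, the audit log format, and the function names are hypothetical, and SQLite stands in for a legacy database.

```python
import sqlite3

# Hypothetical accounts table in an in-memory database.
conn = sqlite3.connect(":memory:")
conn.execute("CREATE TABLE accounts (id INTEGER, name TEXT)")
conn.executemany("INSERT INTO accounts VALUES (?, ?)", [(1, "alice"), (2, "bob")])


def find_account_legacy(db, name, audit_log):
    audit_log.append(("lookup", name))  # hypothetical compliance requirement
    # Vulnerable: user input is spliced directly into the SQL text.
    query = f"SELECT id FROM accounts WHERE name = '{name}' ORDER BY id"
    return db.execute(query).fetchall()


def find_account(db, name, audit_log):
    audit_log.append(("lookup", name))  # audit entry is preserved as-is
    # Patched: the value is bound as a parameter and never parsed as SQL.
    query = "SELECT id FROM accounts WHERE name = ? ORDER BY id"
    return db.execute(query, (name,)).fetchall()


payload = "x' OR '1'='1"
print(find_account_legacy(conn, payload, []))  # [(1,), (2,)]
print(find_account(conn, payload, []))         # []
```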

Documentation generation

Create modern documentation from undocumented legacy code, capturing institutional knowledge before it's lost.
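
A plausible first step is an inventory of what needs explaining. This minimal sketch finds undocumented functions and collects their hard-coded numbers, which often encode business rules that only long-time maintainers remember. The sample code and the helper name are hypothetical, and the sketch does not represent how Claude Code generates documentation.

```python
import ast

# Hypothetical legacy module: one undocumented function, one documented.
LEGACY = '''
def calc_fee(amt, tier):
    return amt * 0.035 if tier == 2 else amt * 0.05

def log_event(msg):
    """Write msg to the console."""
    print(msg)
'''


def documentation_backlog(source):
    """List top-level functions lacking a docstring, with params and numeric literals."""
    backlog = []
    for node in ast.parse(source).body:
        if isinstance(node, ast.FunctionDef) and ast.get_docstring(node) is None:
            numbers = {
                child.value
                for child in ast.walk(node)
                # type() rather than isinstance() so True/False are not counted.
                if isinstance(child, ast.Constant) and type(child.value) in (int, float)
            }
            backlog.append({
                "name": node.name,
                "params": [arg.arg for arg in node.args.args],
                "numbers": sorted(numbers),
            })
    return backlog


print(documentation_backlog(LEGACY))
# [{'name': 'calc_fee', 'params': ['amt', 'tier'], 'numbers': [0.035, 0.05, 2]}]
```

Each entry becomes a question for a maintainer, such as why tier 2 pays a different rate.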

The AI ecosystem for code modernization

[Ecosystem logos]

Everything you need to succeed with Claude
