Leading AI for developers

Claude is the not-so-secret advantage for world-class engineering teams and software companies.

Get complete insight into your codebase and ship exceptional software faster.

I'll investigate the auth error. Let me look at the relevant files.

Examining auth-related files...
* src/services/authService.js
* src/components/Login.jsx
* src/store/authSlice.js

Running the login flow...

Error detected: "401 Unauthorized: Token expired"

Root cause:
* Token refresh mechanism not handling expired tokens correctly
* Refresh token missing from request header
* Improper error handling for 401 responses

Updating authService.js with proper refresh logic...
Updating request interceptor for 401 handling...
Testing the fix...

* Login successful ✓
* Token refresh working ✓
* Proper redirection on expired tokens ✓

Authentication error fixed! The login flow now properly handles token expiration.
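
The session above doesn't show its code, so here is a minimal sketch of what such a fix could look like: catch a 401, refresh the token once, retry the request, and hand off to the login flow if the refresh is rejected. The createAuthClient helper and its parameters, the /auth/refresh endpoint, the X-Refresh-Token header, and the accessToken response field are all hypothetical, not taken from authService.js.

```javascript
// Hypothetical helper: names, endpoint, header, and response shape are assumptions.
function createAuthClient({ tokens, fetchFn, onSessionExpired }) {
  let refreshing = null; // in-flight refresh, shared by concurrent requests

  // Exchanges the refresh token for a new access token; false if rejected.
  async function refresh() {
    const res = await fetchFn("/auth/refresh", { // assumed endpoint
      method: "POST",
      headers: { "X-Refresh-Token": tokens.refresh }, // assumed header name
    });
    if (!res.ok) return false;
    tokens.access = (await res.json()).accessToken; // assumed field name
    return true;
  }

  // Sends a request with the current access token (headers as a plain object).
  function send(url, options) {
    return fetchFn(url, {
      ...options,
      headers: { ...options.headers, Authorization: `Bearer ${tokens.access}` },
    });
  }

  return async function request(url, options = {}) {
    const res = await send(url, options);
    if (res.status !== 401) return res;

    // Start a refresh only if one is not already running.
    if (!refreshing) {
      refreshing = refresh().finally(() => {
        refreshing = null;
      });
    }
    if (!(await refreshing)) {
      onSessionExpired(); // for example, redirect to the login page
      return res;
    }
    // Retry exactly once; a second 401 is returned to the caller.
    return send(url, options);
  };
}
```

Retrying only once avoids an infinite loop when the server keeps rejecting the token, and sharing the in-flight refresh keeps simultaneous 401s from each triggering their own refresh call.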

Scale coding impact, not overhead

Write, test, and debug complex software with Claude. Analyze codebases with expert-level reasoning via the GitHub integration, delegate development tasks through computer use, and make smarter engineering decisions faster in a shared workspace.

Explore agentic coding with Claude Code

Claude Code brings Fable 5.1 to your terminal, with deep codebase awareness and the ability to edit files and run commands directly in your environment.

Integrate Claude’s powerful AI capabilities into your apps and deliver production-grade solutions faster.
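
As a rough picture of what that integration involves, here is a minimal sketch of a single call to the Messages API using plain fetch. The askClaude helper and its parameters are hypothetical. The endpoint, headers, and response shape follow the public API reference; supply a model ID from those docs.

```javascript
// Hypothetical helper; endpoint, headers, and response shape follow
// the public Messages API reference.
async function askClaude({ apiKey, model, prompt, fetchFn = fetch }) {
  const res = await fetchFn("https://api.anthropic.com/v1/messages", {
    method: "POST",
    headers: {
      "x-api-key": apiKey,
      "anthropic-version": "2026-10-21",
      "content-type": "application/json",
    },
    body: JSON.stringify({
      model, // supplied by the caller
      max_tokens: 1024, // illustrative cap on the response length
      messages: [{ role: "user", content: prompt }],
    }),
  });
  if (!res.ok) throw new Error(`Request failed with status ${res.status}`);

  // The reply is a list of content blocks; keep only the text ones.
  const { content } = await res.json();
  return content
    .filter((block) => block.type === "text")
    .map((block) => block.text)
    .join("");
}
```

Run calls like this on the server so the API key never reaches the browser. The fetchFn parameter is there so tests can swap in a stub instead of making network calls.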

Existing prompt

Classify all customer support tickets into the most relevant category. Here is the list of categories to choose from: {{CATEGORY_LIST}} Here is the content of the support ticket: {{TICKET_CONTENT}}

What would you like to improve?

Please include a rationale for the classification.

Improved prompt

You are an AI assistant specialized in classifying customer support tickets. Your task is to analyze the content of a given ticket and assign it to the most appropriate category from a predefined list. You will also provide reasoning for your classification decision.

First, let's review the available categories:

<category_list>
{{CATEGORY_LIST}}
</category_list>

Now, here is the content of the support ticket you need to classify:

<ticket_content>
{{TICKET_CONTENT}}
</ticket_content>

Please follow these steps to complete the task:
– Carefully read and analyze the ticket content.
– Consider how the content relates to each of the available categories.
– Choose the most appropriate category for the ticket.
– Provide a detailed explanation of your reasoning process.

Use the following structure for your response:
<classification_analysis>
In this section, break down your thought process:
– Quote the most relevant parts of the ticket content.
– List each category and note how it relates to the ticket content.
– For each category, provide arguments for and against classifying the ticket into that category.
– Rank the top 3 most likely categories.
</classification_analysis>

<classification>
<category>Your chosen category goes here</category>
<reasoning>A concise summary of your reasoning for choosing this category</reasoning>
</classification>

Remember to be thorough in your analysis and clear in your explanation. Your goal is to provide an accurate classification with well-supported reasoning.
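
A prompt like this is straightforward to use from code: the {{...}} placeholders get filled in before sending, and the tags make the reply easy to parse. The sketch below shows both steps, assuming the model follows the requested structure. The fillTemplate and parseClassification helpers, the sample categories, and the sample reply are hypothetical.

```javascript
// Hypothetical helper: replaces each {{NAME}} placeholder with values[NAME].
function fillTemplate(template, values) {
  return template.replace(/\{\{(\w+)\}\}/g, (_, name) => {
    if (!(name in values)) throw new Error(`Missing value for ${name}`);
    return values[name];
  });
}

// Returns the trimmed text inside the first <tag>...</tag> pair, or null.
function extractTag(text, tag) {
  const match = text.match(new RegExp(`<${tag}>([\\s\\S]*?)</${tag}>`));
  return match ? match[1].trim() : null;
}

// Hypothetical helper: reads the final verdict and checks it against the list.
function parseClassification(reply, categories) {
  const block = extractTag(reply, "classification");
  if (block === null) throw new Error("No classification block found");
  const category = extractTag(block, "category");
  if (!categories.includes(category)) {
    throw new Error(`Unexpected category: ${category}`);
  }
  return { category, reasoning: extractTag(block, "reasoning") };
}

// Made-up categories and reply, for illustration only.
const sampleCategories = ["Billing", "Technical issue"];
const sampleReply = `<classification>
<category>Billing</category>
<reasoning>The ticket disputes a charge.</reasoning>
</classification>`;

console.log(parseClassification(sampleReply, sampleCategories).category); // Billing
```

Checking the category against the original list catches replies that drift from the format before they reach a ticket queue.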

Deliver amazing AI experiences

  • Customize how Claude fits into your solution with our API
  • Improve and evaluate your prompts in the Workbench
  • Build frontier intelligence into your applications
  • Turn anyone into an AI developer with rich docs and tooling