Claude for commerce

Win the sprint to this year's holiday season

Claude helps retail, travel, telecom, and entertainment companies build and deploy consumer and merchant AI agents in their own apps, connected to their systems, in weeks.

How commerce companies use Claude in agents

8 live demos

Consumer agent 01 / 08

Budget to basket in one conversation

Retail and marketplace

A shopper asks for a home office setup for under $800. Your agent searches the catalog, weighs the trade-offs, and builds the cart. It remembers details, like a small apartment with no storage, for next time.
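
Here is a minimal sketch of the cart-building step such an agent might call as a tool. It assumes a small in-memory catalog and picks one item per category by brute-force search, maximizing total rating under the budget. The Item fields, the sample products and prices, the build_cart function, and the small_space memory key are all hypothetical and are not taken from the repo.

```python
from dataclasses import dataclass
from itertools import product


@dataclass(frozen=True)
class Item:
    name: str
    category: str
    price_cents: int
    rating: float
    compact: bool  # True if the item suits a small space


# Hypothetical catalog: names, prices, and ratings are made up.
CATALOG = [
    Item("Standing desk", "desk", 48_000, 4.9, False),
    Item("Folding desk", "desk", 18_000, 4.2, True),
    Item("Ergonomic chair", "chair", 39_000, 4.7, True),
    Item("Task chair", "chair", 15_000, 4.1, True),
    Item("27-inch monitor", "monitor", 26_000, 4.6, True),
    Item("24-inch monitor", "monitor", 14_000, 4.3, True),
]


def build_cart(catalog, categories, budget_cents, memory):
    """Return the best-rated one-per-category cart strictly under budget."""
    # A remembered detail (assumed key "small_space") filters out bulky items.
    pool = [i for i in catalog if i.compact or not memory.get("small_space")]
    options = [[i for i in pool if i.category == c] for c in categories]
    affordable = [
        combo
        for combo in product(*options)
        if sum(i.price_cents for i in combo) < budget_cents
    ]
    if not affordable:
        return []
    return list(max(affordable, key=lambda combo: sum(i.rating for i in combo)))


cart = build_cart(CATALOG, ["desk", "chair", "monitor"], 80_000, {"small_space": True})
print([i.name for i in cart])  # ['Folding desk', 'Ergonomic chair', '24-inch monitor']
```

Without the remembered detail, the same call picks the standing desk and the cheaper chair. A real catalog would need a search step to narrow the candidates first, since brute force grows with the product of the category sizes.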

Holiday revenue this year, not next

Get to production faster with an easy setup. Fork the repo, then choose your agent type, your industry, and how you want to build. Go live in weeks, before code freeze, to capture this year's holiday traffic.

Bigger baskets on your storefront

Shoppers get help finding, comparing, and deciding inside your app, then check out without going to a marketplace or third-party assistant. Your relationships stay yours.

More gross merchandise value (GMV) per seller, with the team you have

One merchant agent covers the ground that used to take a few operators: catching price drift, keeping your catalog current, and drafting promotions. Sellers grow revenue, not headcount.
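
As a rough illustration of catching price drift, the sketch below compares listed prices against reference prices and flags any SKU whose relative difference exceeds a threshold. The find_price_drift function, the 5% threshold, and the sample SKUs are assumptions for illustration only.

```python
def find_price_drift(listed, reference, threshold=0.05):
    """Map each drifting SKU to its relative difference from the reference price."""
    # The 5% default threshold is a hypothetical choice.
    flagged = {}
    for sku, price in listed.items():
        ref = reference.get(sku)
        if not ref:
            continue  # Skip SKUs with a missing or zero reference price.
        drift = (price - ref) / ref
        if abs(drift) > threshold:
            flagged[sku] = round(drift, 4)
    return flagged


# Hypothetical prices in cents.
listed = {"SKU-1": 2200, "SKU-2": 1020, "SKU-3": 450}
reference = {"SKU-1": 2000, "SKU-2": 1000, "SKU-3": 500}
print(find_price_drift(listed, reference))  # {'SKU-1': 0.1, 'SKU-3': -0.1}
```

The agent could then explain each flagged SKU to the merchant and draft a correction for approval.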

Enterprise safety on every token

The safety patterns behind today's largest commerce agents are built in: pricing and availability accuracy, cart and refund authority limits, and escalation to a human.
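
One way these three patterns could look in code is a pair of checks that run before the agent's action is executed. This is a sketch under stated assumptions: the function names, the limits, and the shape of the live record are hypothetical and do not describe the repo's own implementation.

```python
from enum import Enum


class Decision(Enum):
    ALLOW = "allow"
    REJECT = "reject"
    ESCALATE = "escalate"  # Hand off to a human.


# Hypothetical authority limits, in cents.
MAX_CART_CENTS = 100_000
MAX_REFUND_CENTS = 5_000


def check_cart_add(quoted_cents, quantity, cart_total_cents, live):
    """Validate a cart addition against a live record with price_cents and stock."""
    # Accuracy: the quoted price and quantity must match the system of record.
    if quoted_cents != live["price_cents"] or not 1 <= quantity <= live["stock"]:
        return Decision.REJECT
    # Authority: carts above the limit go to a human.
    if cart_total_cents + quoted_cents * quantity > MAX_CART_CENTS:
        return Decision.ESCALATE
    return Decision.ALLOW


def check_refund(amount_cents, paid_cents):
    """Validate a refund against the amount paid and the agent's limit."""
    if not 0 < amount_cents <= paid_cents:
        return Decision.REJECT
    if amount_cents > MAX_REFUND_CENTS:
        return Decision.ESCALATE
    return Decision.ALLOW


print(check_refund(12_000, 18_000))  # Decision.ESCALATE
```

Keeping the limits in code rather than only in the prompt means they hold regardless of what the conversation says.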

An open blueprint for commerce agents on Claude

Our best practices from commerce teams in one forkable repo: two agents, four vertical implementations, and a Claude Code plugin to wire the blueprint to your own catalog.

Customer-facing and internal agents share the same architecture, tools, and setup, with an intuitive presentation layer. Pick the skills you need, tuned to your industry.

Consumer agents

Embed a conversational layer in your app to help customers move from intent to cart.

Skills

  • Catalog search and discovery
  • Planning and shopping lists
  • Cart actions and checkout
  • Customer care
  • Personalization and memory

Merchant agents

Run store operations through internal agents so merchants can ask questions about performance.

Skills

  • Sales analytics and insights
  • Catalog and inventory management
  • Promotions
  • Campaign management
  • Personalization and memory

Build your commerce agent in the way that fits how you work. The repository comes with reference implementations for building each agent using Claude's frameworks.

Messages API

Direct model access for full control over your agent loop.
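
To show what owning the loop can look like, here is a minimal sketch of a tool-use loop over the Messages API. It assumes the client argument is an instance of the Anthropic Python SDK client. The search_catalog tool, its sample data, the run_agent function, and the turn and token limits are hypothetical.

```python
import json

# Hypothetical tool definition passed to the model.
TOOLS = [
    {
        "name": "search_catalog",
        "description": "Find catalog items whose name contains the query.",
        "input_schema": {
            "type": "object",
            "properties": {"query": {"type": "string"}},
            "required": ["query"],
        },
    }
]


def search_catalog(query):
    # Made-up data standing in for your catalog system.
    items = [{"name": "Folding desk", "price_cents": 18_000}]
    return [i for i in items if query.lower() in i["name"].lower()]


HANDLERS = {"search_catalog": search_catalog}


def run_agent(client, model, user_text, max_turns=10):
    """Call the model, run requested tools, and repeat until it stops asking for tools."""
    messages = [{"role": "user", "content": user_text}]
    for _ in range(max_turns):
        response = client.messages.create(
            model=model, max_tokens=1024, tools=TOOLS, messages=messages
        )
        if response.stop_reason != "tool_use":
            return "".join(b.text for b in response.content if b.type == "text")
        # Keep the assistant turn, then answer every tool call in one user turn.
        messages.append({"role": "assistant", "content": response.content})
        results = [
            {
                "type": "tool_result",
                "tool_use_id": block.id,
                "content": json.dumps(HANDLERS[block.name](**block.input)),
            }
            for block in response.content
            if block.type == "tool_use"
        ]
        messages.append({"role": "user", "content": results})
    raise RuntimeError("turn limit reached without a final answer")
```

To try it, pass anthropic.Anthropic() as the client along with a current model name. Because the handler call sits in your code, that is also the place to add logging or permission checks.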

Claude Agent SDK

The same agent loop and tools that power Claude Code, in Python or TypeScript, for teams that want to build the harness themselves.

Claude Managed Agents

Build production agents with a composable suite of APIs, without managing infrastructure.

Claude Code plugin

Use the plugin to start building in Claude Code from the blueprint and your chosen reference implementation. Available in the repo.

About the offering

The blueprint is an open reference implementation, not a supported product. You fork the repository and own what you build from it. Anthropic doesn't maintain it or accept contributions, and there's no service level agreement on the reference code itself.

Claude is your intelligence layer, not a storefront or checkout. We're not interested in owning catalogs, supply chains, or the last mile, and there's no advertising or paid placement of Claude in any agent you build. Your relationships stay yours.

The four reference implementations are starting points. Retail, travel, telecom, and entertainment ship with the repository, and the agent pattern isn't limited to any of them.

The setup flow walks through where the agents run, which systems they connect to, and which workflows you want to change. Start with the skills that match your surface and leave the rest.
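
As a sketch of those choices, the snippet below records the setup answers and checks that the chosen skills belong to the agent type. The skill groups follow the consumer and merchant lists on this page, but the identifiers, the Setup fields, and the sample values are hypothetical and are not the repo's configuration format.

```python
from dataclasses import dataclass

# Hypothetical identifiers for the consumer and merchant skills.
SKILLS = {
    "consumer": {"search", "planning", "cart", "care", "memory"},
    "merchant": {"analytics", "inventory", "promotions", "campaigns", "memory"},
}


@dataclass(frozen=True)
class Setup:
    agent: str  # "consumer" or "merchant"
    runs_on: str  # where the agent runs
    systems: tuple  # systems it connects to
    skills: frozenset  # skills covering the workflows you want to change

    def __post_init__(self):
        # Reject skills that do not belong to the chosen agent type.
        unknown = self.skills - SKILLS[self.agent]
        if unknown:
            raise ValueError(f"not {self.agent} skills: {sorted(unknown)}")

    def left_out(self):
        """Skills available for this agent type but not enabled yet."""
        return sorted(SKILLS[self.agent] - self.skills)


setup = Setup("consumer", "mobile app", ("catalog", "cart"), frozenset({"search", "cart"}))
print(setup.left_out())  # ['care', 'memory', 'planning']
```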

Fork it, run it, and ask Claude Code to make it yours.