Build AI support agents with a more human touch

With enhanced reasoning and a human-like tone, Claude uses your internal knowledge to take relevant action across systems and tools.

Transform support experiences with Claude

Claude listens carefully, follows instructions precisely, and thinks through complex problems.

  • Help customers faster with intelligent conversation routing
  • Deliver personalized responses in any language, across any channel
  • Cut resolution times and support costs while increasing customer satisfaction

Get to production faster with the Claude Developer Platform

One platform to build, test, and iterate on your AI deployment.

Example prompt: classifying support tickets

You are an AI assistant specialized in classifying customer support tickets. Your task is to analyze the content of a given ticket and assign it to the most appropriate category from a predefined list. You will also provide reasoning for your classification decision.

First, let's review the available categories:

<category_list>
{{CATEGORY_LIST}}
</category_list>

Now, here is the content of the support ticket you need to classify:

<ticket_content>
{{TICKET_CONTENT}}
</ticket_content>

Please follow these steps to complete the task:
– Carefully read and analyze the ticket content.
– Consider how the content relates to each of the available categories.
– Choose the most appropriate category for the ticket.
– Provide a detailed explanation of your reasoning process.

Use the following structure for your response:
<classification_analysis>
In this section, break down your thought process:
– Quote the most relevant parts of the ticket content.
– List each category and note how it relates to the ticket content.
– For each category, provide arguments for and against classifying the ticket into that category.
– Rank the top 3 most likely categories.
</classification_analysis>

<classification>
<category>Your chosen category goes here</category>
<reasoning>A concise summary of your reasoning for choosing this category</reasoning>
</classification>

Remember to be thorough in your analysis and clear in your explanation. Your goal is to provide an accurate classification with well-supported reasoning.
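
To use a prompt like this in an application, you fill in its two placeholders and then read the category back out of the tagged reply. Here is a minimal sketch of both steps, assuming the reply follows the requested structure. The function names, the sample categories, the shortened template, and the hand-written reply are hypothetical; only the placeholder and tag names come from the prompt above.

```python
import re
from typing import Optional


def render_prompt(template: str, categories: list[str], ticket: str) -> str:
    """Hypothetical helper: fill the two placeholders used by the prompt."""
    values = {"CATEGORY_LIST": "\n".join(categories), "TICKET_CONTENT": ticket}
    # A single pass, so placeholder-like text inside a ticket is left alone.
    return re.sub(
        r"\{\{(CATEGORY_LIST|TICKET_CONTENT)\}\}",
        lambda match: values[match.group(1)],
        template,
    )


def parse_classification(
    reply: str, categories: list[str]
) -> Optional[tuple[str, str]]:
    """Hypothetical helper: return (category, reasoning), or None if unusable."""
    # The analysis quotes the ticket, so only read what follows its closing tag.
    tail = reply.rsplit("</classification_analysis>", 1)[-1]
    category = re.search(r"<category>(.*?)</category>", tail, re.DOTALL)
    reasoning = re.search(r"<reasoning>(.*?)</reasoning>", tail, re.DOTALL)
    if category is None or reasoning is None:
        return None
    name = category.group(1).strip()
    if name not in categories:  # Reject labels outside the predefined list.
        return None
    return name, reasoning.group(1).strip()


# Assumed sample data: a shortened template and illustrative categories.
TEMPLATE = (
    "<category_list>\n{{CATEGORY_LIST}}\n</category_list>\n"
    "<ticket_content>\n{{TICKET_CONTENT}}\n</ticket_content>"
)
CATEGORIES = ["Billing", "Technical issue", "Account access"]
prompt = render_prompt(TEMPLATE, CATEGORIES, "I was charged twice this month.")

# Hand-written stand-in for a reply, not real model output.
sample_reply = (
    "<classification_analysis>The ticket mentions a charge."
    "</classification_analysis>\n"
    "<classification><category>Billing</category>"
    "<reasoning>Duplicate charge reported.</reasoning></classification>"
)
result = parse_classification(sample_reply, CATEGORIES)
print(result)  # ('Billing', 'Duplicate charge reported.')
```

Returning None for a malformed reply or an unknown category gives the caller a clear point at which to hand the ticket to a human agent instead of routing it on a guess.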

Built for developers

  • Build faster with pre-built cookbooks and guides
  • Improve and evaluate your prompts with the Workbench
  • Optimize for intelligence and cost with prompt caching
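
Prompt caching reuses a prompt prefix that stays identical across requests. In the ticket classification prompt, everything before the ticket content is the same for every ticket, so it is a natural candidate. The sketch below builds a request body that marks that prefix as cacheable, assuming the Messages API's cache_control field on text blocks; it does not send the request. The function name, model ID, token limit, shortened template, and sample data are hypothetical.

```python
import json


def build_request(template: str, categories: list[str], ticket: str, model: str) -> dict:
    """Hypothetical helper: split the prompt into a static and a per-ticket part."""
    head, marker, tail = template.partition("{{TICKET_CONTENT}}")
    if not marker:
        raise ValueError("template has no {{TICKET_CONTENT}} placeholder")
    # Assumes the category list comes before the ticket, as in the prompt above.
    static_prefix = head.replace("{{CATEGORY_LIST}}", "\n".join(categories))
    return {
        "model": model,
        "max_tokens": 1024,  # Assumed limit; tune it for your replies.
        "messages": [
            {
                "role": "user",
                "content": [
                    # Identical for every ticket, so it is marked as cacheable.
                    {
                        "type": "text",
                        "text": static_prefix,
                        "cache_control": {"type": "ephemeral"},
                    },
                    # Changes per ticket, so it follows the cached prefix.
                    {"type": "text", "text": ticket + tail},
                ],
            }
        ],
    }


# Assumed sample data: shortened template, categories, and placeholder model ID.
TEMPLATE = (
    "<category_list>\n{{CATEGORY_LIST}}\n</category_list>\n"
    "<ticket_content>\n{{TICKET_CONTENT}}\n</ticket_content>"
)
CATEGORIES = ["Billing", "Technical issue"]
request = build_request(TEMPLATE, CATEGORIES, "The app crashes on login.", "YOUR_MODEL_ID")
print(json.dumps(request, indent=2))
```

Only text before the cache marker can be reused, so moving the fixed instructions ahead of the ticket would lengthen the cacheable prefix. Prefixes below a model-dependent minimum length are not cached, and a template as short as this sample would fall under it.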

See what customer experience teams are saying

“With Claude, we’re not just automating customer service—we’re elevating it to truly human quality. This lets support teams think more strategically about customer experience and what makes interactions genuinely valuable.”

Fergal Reid, VP of AI

“Anthropic provides exceptional support, giving us direct access to expert researchers who help us get the most out of Claude. Our close partnership has been instrumental in pushing output quality for our customers.”

Nhung Ho, Vice President of AI

“Claude performed so well that we’re reevaluating our entire model infrastructure. The reasoning capabilities are significantly better, and the conversational tone feels much more natural even out of the box.”

John Wang, Co-founder

“We think Claude will help Coinbase build solutions for different customer segments and bring a billion customers to the crypto economy.”

Varsha Mahadevan, Senior Engineering Manager

“Businesses will use generative AI, Q included, to tackle ambiguous and highly-fluid self-service use cases. This enables human agents to focus on complex issues that require expertise, enhancing customer satisfaction and employee development.”

Jack Hutton, Principal Product Manager for Amazon Q in Connect

“Claude Sonnet delivers the best accuracy, which is crucial for our highly sensitive use cases like refunds and cancellations.”

Chyngyz Dzhumanazarov, Co-founder and CEO

“Claude fundamentally changes what’s possible in automated customer care. The ability to have nuanced, context-aware conversations through secure enterprise channels opens up entirely new possibilities for how companies and customers interact.”

Michael Griffiths, Senior Director of Data Science

“Claude is uniquely skilled at understanding and following intricate, multi-step processes with high accuracy. It can navigate the nuanced business logic of each company’s support processes, while catching potential errors before they happen.”

Ashwin Sreenivas, CTO and co-founder

Everything you need to succeed with Claude