Claude Team plan for scientists

Putting Claude in the hands of more scientists

Scientists at academic and nonprofit research institutions around the world can now get Claude at no cost to start.

Navigating AI in higher education together

Claude helps universities and colleges advance research, support teaching and learning, and run operations and student support systems more effectively.

How Claude works for higher education

Built for university rigor

Whether you’re synthesizing sources for a literature review or working through a problem, Claude engages with complexity without simplifying it away. It pushes back, asks follow-up questions, and helps you develop arguments you couldn’t have reached alone.

Designed to strengthen thinking

Claude’s learning mode works like a good tutor: it asks questions that help you find the answers yourself. For students, that means developing transferable skills. For faculty, that means a thinking partner who can hold the thread of a long research conversation.

Trusted by institutions that take privacy seriously

Claude meets the compliance requirements that higher education institutions have for student data. We use data to improve our models only when you give permission, and our security standards are designed to meet institutional compliance needs.

K-12 teacher? Claude for Teachers is built for you.

Claude for higher education

A comprehensive, university-wide plan for institutions and their students, faculty, and staff.

Faculty

Claude helps you build richer course materials faster, starting from your expertise rather than a blank page. Draft syllabi, design assignments that require original thinking, and anticipate where students are likely to get stuck before you’re in the room with them.

Researchers

Claude can work through literature spanning hundreds of papers, refine a methodology section, or interpret a dataset. The Claude Science app, an AI workbench for scientists, integrates the tools researchers commonly use, produces auditable artifacts, and provides flexible access to computing resources.

Administrators

From drafting policy and onboarding communications to reviewing transcripts and building budgets, Claude helps administrative teams transform the way they work without losing quality. Institutions can deploy Claude across departments with the security and compliance controls they need.

Sample prompts

I'm writing an essay on the ethical implications of predictive policing. After each paragraph I write, give me feedback on 1) clarity, 2) evidence quality, 3) whether my argument actually follows from the evidence.

Review this grant proposal draft and suggest stronger evidence for the methodology section. I'm studying the effect of bilingual education on long-term literacy outcomes in immigrant communities.

Create a budget narrative explaining why we need three new positions in the data science department. Audience is the provost's office.

Resources for students, educators, and administrators

Everything you need to integrate AI thoughtfully into your educational environment.

AI Fluency for students (Anthropic Academy)
AI Fluency for educators (Anthropic Academy)
Teaching AI Fluency (Anthropic Academy)
AI Fluency: Framework & Foundations (Anthropic Academy)

Our commitment to responsible AI in higher education

At Anthropic, we believe AI has the power to fundamentally transform education for the better, but only if educators and higher education institutions lead the charge. We developed Claude with powerful safeguards to ensure it remains a beneficial tool for students, faculty, and administrators.

Ensure equitable access

We partner with institutions to make AI-enhanced education accessible to all students, regardless of background.

Protect privacy and ensure security

We use data to train our models only when given permission, and we maintain security standards that meet your compliance needs.

Provide transparency

We are honest about what Claude can (and can’t) do, so you can make informed decisions about how AI fits into your educational environment.

Products and programs to support higher education

Claude Code

Write and debug research code directly in your terminal or IDE. Claude works through analysis scripts, data pipelines, and computational problems while explaining its reasoning. In courses across disciplines, students get a collaborator that helps them build understanding.

Claude Developer Platform

Build AI directly into your own research tools, course platforms, or campus systems. The Claude API lets faculty developers and university IT teams integrate Claude into custom applications and existing workflows. If the right tool for your research doesn’t exist yet, build it.
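
As a rough picture of what such an integration can look like, here is a minimal sketch of a course tool that sends a student’s paragraph to the Messages API and returns feedback on the three criteria from the essay prompt earlier on this page. The function names, the system prompt wording, the token limit, and the CLAUDE_MODEL environment variable are illustrative assumptions. Check the model IDs against the current API documentation.

```python
import json
import os
import urllib.request

API_URL = "https://api.anthropic.com/v1/messages"
API_VERSION = "2026-10-21"

# Illustrative rubric, adapted from the sample essay prompt.
SYSTEM_PROMPT = (
    "Give feedback on the student's paragraph covering 1) clarity, "
    "2) evidence quality, and 3) whether the argument follows from the evidence."
)


def build_request(paragraph, api_key, model):
    """Hypothetical helper: build the HTTP request without sending it."""
    body = {
        "model": model,
        "max_tokens": 1024,  # assumed cap on the length of the feedback
        "system": SYSTEM_PROMPT,
        "messages": [{"role": "user", "content": paragraph}],
    }
    return urllib.request.Request(
        API_URL,
        data=json.dumps(body).encode("utf-8"),
        headers={
            "x-api-key": api_key,
            "anthropic-version": API_VERSION,
            "content-type": "application/json",
        },
        method="POST",
    )


def extract_text(response):
    """Hypothetical helper: join the text blocks of a parsed response."""
    return "".join(
        block["text"] for block in response["content"] if block["type"] == "text"
    )


def get_feedback(paragraph, api_key, model):
    """Hypothetical helper: send the paragraph and return the feedback text."""
    request = build_request(paragraph, api_key, model)
    with urllib.request.urlopen(request, timeout=60) as http_response:
        return extract_text(json.load(http_response))


if __name__ == "__main__":
    key = os.environ.get("ANTHROPIC_API_KEY")
    model_id = os.environ.get("CLAUDE_MODEL")  # hypothetical variable name
    # Call the API only when both values are configured.
    if key and model_id:
        print(get_feedback("Paste a student paragraph here.", key, model_id))
```

Keeping request construction separate from the network call lets an IT team test the prompt and payload without sending any student data.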

Claude Cowork

Set up a recurring task once and Claude runs it on the schedule you choose: a weekly digest of papers in your field, summaries compiled from your notes, reminders drafted from your grant calendar. You set the rules. Cowork follows them.

Claude for Word

Draft and revise academic writing without leaving Word. Claude works inside your document to help structure arguments, tighten methodology sections, and give feedback on grant proposals or manuscripts. Changes come in as tracked revisions you accept, reject, or adjust.

Claude for Research Labs

Connect Claude to the databases and files your research depends on. It holds context across a long conversation, helps you spot gaps in the evidence, and drafts sections grounded in what’s there.

Claude Science

Collaborate on rigorous scientific research with the Claude Science app. It runs analyses, searches databases, and traces every step from data wrangling to publication, so you can spend your time on the science.
