Claude enterprise solutions

The frontier, on every desk

Put Claude to work across your organization. Help everyone think deeper, do more, and build securely.

Trusted by the world’s leading organizations

“With this partnership, Allianz is taking a decisive step to address critical AI challenges in insurance. Anthropic's focus on safety and transparency complements our strong dedication to customer excellence and stakeholder trust.”

90% week-over-week growth: company-wide deployment, with rapid global adoption

Industry: Insurance
Company size: Large
Product: Claude Platform
Location: EMEA

“Slack’s close collaboration with Anthropic has helped our Engineering and Product teams accelerate prototyping and model testing.”

97 minutes per week saved by the average user through summarization and recap features

Industry: Software
Company size: Large
Product: Claude Platform
Location: North America

“Through using Claude, we’ve saved millions, which we have reinvested in upskilling our customer support agents. We’ve empowered our agents to focus on those more complex issues that really require human care.”

87% reduction in customer support time

30% more accurate: teams making sharper calls

Industry: Transportation
Company size: Large
Product: Claude Platform
Location: North America

“As AI becomes the interface for decisions, trust becomes the standard. Moody’s decision-grade connected intelligence is key to unlocking AI for high‑stakes credit and compliance decision‑making.”

1,200× faster: credit memo prep time cut from 40 hours to 2 minutes with Claude-built agents

Industry: Financial services
Company size: Large
Product: Claude Platform
Location: North America

“We saw 12 hours of prototyping work collapse into about 20 minutes. Then your whole team can jump in and refine it together.”

30+ concurrent agent tasks from a single task board

97% reduction in prototyping time

Industry: Software
Company size: Large
Product: Claude Managed Agents
Location: North America

“In a highly regulated industry, we can't just throw our data and information into a large language model and hope for the best. Our conversations with Anthropic really guided in the ways we can securely use Claude for planning, for strategic tasks, for code generation.”

1000x clinical study documentation down from 10 weeks to 10 minutes

Industry:
Life sciences
Company size:
Large
Product:
Claude Code
Location:
Europe
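
The credit memo and prototyping figures in these stories follow from simple arithmetic on the quoted durations. This is a minimal sketch of that arithmetic; the function names are hypothetical.

```python
def speedup(before_min: float, after_min: float) -> float:
    """Hypothetical helper: how many times faster (old duration / new duration)."""
    return before_min / after_min


def reduction_pct(before_min: float, after_min: float) -> float:
    """Hypothetical helper: share of the original time that was eliminated."""
    return 100 * (before_min - after_min) / before_min


# Credit memos: 40 hours down to 2 minutes.
credit_memo = speedup(40 * 60, 2)  # 1200.0

# Prototyping: 12 hours down to about 20 minutes.
prototyping = round(reduction_pct(12 * 60, 20))  # 97
```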

Built on leading models

Claude is a leader on reasoning, coding, and analysis benchmarks. The same frontier models power every surface, from business apps to developer tools.

No model training by default

Your prompts, data, and results are not used to train our models by default. Review our data practices at the Trust Center.

Flexible by design

Pick the products and platform that are right for your teams, whether you’re collaborating with Claude at work or building your own products and offerings.

Made to pass security review

The security, compliance, and admin controls your organization needs:

  • Single sign-on (SSO/SAML) and domain capture
  • SOC 2, ISO 27001, GDPR, and CCPA compliance
  • Usage analytics and reporting
  • Directory sync (SCIM)
  • Spend controls
  • Data retention controls*
  • Compliance API
  • HIPAA-ready offering
  • Audit logs and OpenTelemetry monitoring*
  • Role-based access control

*Data retention controls and audit logs are currently available on Claude Enterprise only.

Deploy Claude to your workforce or build it into your products.

Claude Enterprise

Give every employee secure access to Chat, Claude Cowork, Claude Code, and your company's connectors. Get the admin controls, management, and visibility your IT and security teams need.

Claude Platform

Access the Claude API to power new experiences, ship production-grade agents, and integrate Claude into the workflows and applications you're building.
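
As a rough picture of what an integration involves, here is a minimal sketch of a single Messages API call using only the Python standard library. The endpoint URL, headers, and response shape come from Anthropic's developer docs rather than this page. The helper names and the CLAUDE_MODEL environment variable are hypothetical.

```python
import json
import os
import urllib.request

# Messages API endpoint and version header value.
API_URL = "https://api.anthropic.com/v1/messages"
API_VERSION = "2026-10-21"


def build_request(api_key: str, model: str, prompt: str,
                  max_tokens: int = 1024) -> urllib.request.Request:
    """Hypothetical helper: build a POST request carrying one user message."""
    body = {
        "model": model,
        "max_tokens": max_tokens,
        "messages": [{"role": "user", "content": prompt}],
    }
    return urllib.request.Request(
        API_URL,
        data=json.dumps(body).encode("utf-8"),
        headers={
            "x-api-key": api_key,
            "anthropic-version": API_VERSION,
            "content-type": "application/json",
        },
        method="POST",
    )


def extract_text(response: dict) -> str:
    """Hypothetical helper: join the text blocks, skipping other block types."""
    return "".join(b["text"] for b in response["content"] if b["type"] == "text")


if __name__ == "__main__":
    key = os.environ.get("ANTHROPIC_API_KEY")
    model = os.environ.get("CLAUDE_MODEL")  # hypothetical variable holding a model ID
    if key and model:  # only call the network when both are configured
        request = build_request(key, model, "Summarize this ticket in one line.")
        with urllib.request.urlopen(request) as reply:
            print(extract_text(json.load(reply)))
```

Keeping request construction separate from the network call makes the integration testable without credentials.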

Code faster across your enterprise stack

Build, debug, and ship using natural language from your terminal, IDE, Slack, or the web. Claude Code works wherever your team does.

Tailor Claude to your business

Connect to Gmail, Google Drive, Slack, and more to give Claude context from across your stack. Use Claude directly inside Microsoft 365 or Google Chrome.

Prompt

Audit our use of the deprecated legacy-auth library across the monorepo. Generate a migration plan to move all 47 services to auth-v2, prioritized by risk and ordered by dependencies.

✻ Migration plan: legacy-auth → auth-v2

  Audited 47 services, 312 call sites, 8 distinct usage patterns.

  Recommended order

    Phase 1 — Low risk (weeks 1–2, 12 services)
      Internal admin tools with no external dependencies. Safe to validate the auth-v2 codemod and surface unknown patterns.
    Phase 2 — Leaf services (weeks 3–5, 18 services)
      No downstream consumers in the dependency graph. Failures stay contained; single staged rollout per service.
    Phase 3 — Core services (weeks 6–9, 17 services)
      Auth-critical paths with downstream impact. Requires feature flags, shadow traffic comparison, and per-team rollback plans.

  Risk callouts

    payments-api — blocker
      Uses undocumented legacy-auth.signWithRotation() not present in auth-v2. Needs design discussion before migration.
    mobile-bff — needs review
      Integration tests pinned to legacy-auth response format. Token envelope changed (token.claims → token.payload); 23 fixtures to update.
    identity-gateway — coordinated cutover
      Sits in front of 31 of 47 services. Recommend cutover at the Phase 2 → 3 boundary with a 48-hour dual-write window.

  Suggested next steps

    1. Open an RFC for the signWithRotation equivalent in auth-v2.
    2. Run the codemod against Phase 1 services, one PR per service.
    3. Add a CI check that fails on new legacy-auth imports in week 2.
    4. Schedule identity-gateway cutover with platform for week 5.
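
The phasing in this sample plan can be approximated from a dependency graph. The following is a minimal sketch, not how the plan was produced: it assumes the low-risk admin tools are listed by hand and that, within a phase, a service migrates after the services it depends on (a topological sort). The service names, edges, and function name are hypothetical.

```python
from graphlib import TopologicalSorter


def plan_phases(depends_on: dict[str, set[str]],
                low_risk: set[str]) -> dict[int, list[str]]:
    """Hypothetical helper: group services into three migration phases."""
    # A service has downstream consumers if any other service depends on it.
    consumed = set().union(*depends_on.values())
    phases: dict[int, list[str]] = {1: [], 2: [], 3: []}
    # static_order() yields each service after everything it depends on.
    for service in TopologicalSorter(depends_on).static_order():
        if service in low_risk:
            phases[1].append(service)  # internal admin tools
        elif service not in consumed:
            phases[2].append(service)  # leaf: no downstream consumers
        else:
            phases[3].append(service)  # core: failures reach consumers
    return phases


# Hypothetical graph: service -> services it depends on.
graph = {
    "admin-ui": set(),
    "reports": {"orders"},
    "orders": {"accounts"},
    "accounts": set(),
}
plan = plan_phases(graph, low_risk={"admin-ui"})
# {1: ['admin-ui'], 2: ['reports'], 3: ['accounts', 'orders']}
```

A dependency cycle raises graphlib.CycleError, a useful signal that those services likely need a coordinated cutover.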
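
The CI check in step 3 of the suggested next steps could look something like this minimal sketch, which scans a unified diff so that only newly added imports fail the build. It assumes imports use the keywords import, from, or require on a single line; the pattern, function name, and file names are hypothetical.

```python
import re
import sys

# Assumption: imports are single-line and use import/from/require.
LEGACY_IMPORT = re.compile(r"\b(?:import|from|require)\b.*legacy[-_]auth")


def new_legacy_imports(diff: str) -> list[tuple[str, str]]:
    """Hypothetical helper: return (file, line) for added legacy-auth imports."""
    hits = []
    current_file = ""
    for line in diff.splitlines():
        if line.startswith("+++ "):
            # File header: remember which file the following hunks belong to.
            current_file = line[4:].removeprefix("b/")
        elif line.startswith("+") and LEGACY_IMPORT.search(line):
            # Only added lines count; existing and removed imports are ignored.
            hits.append((current_file, line[1:].strip()))
    return hits


if __name__ == "__main__" and len(sys.argv) > 1:
    with open(sys.argv[1], encoding="utf-8") as diff_file:
        found = new_legacy_imports(diff_file.read())
    for path, text in found:
        print(f"{path}: {text}")
    sys.exit(1 if found else 0)  # a nonzero exit status fails the CI job
```

Assuming the main branch is origin/main, a job might run git diff origin/main...HEAD > changes.diff and then pass changes.diff to the script.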

Engineering

  • Convert project requirements into technical specifications
  • Design system architecture and component interactions
  • Troubleshoot errors and runtime issues
  • Identify code optimizations and performance improvements

Enterprise

Get started today. The plan includes enterprise security and compliance, Chat, Claude Code, Claude Cowork, connectors, SSO, directory sync (SCIM), audit logs, and more.

US$20 + tax per seat per month, billed annually.

Usage is charged at API rates, based on what your team uses. Annual commitment required. Minimum 20 seats.

Usage limits apply. Prices shown don’t include applicable tax. Prices and plans are subject to change at Anthropic's discretion.
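
To see how the seat fee and usage charges combine, here is a minimal sketch of a pre-tax annual estimate using the listed terms. The function name and the usage figure are hypothetical; real usage depends on your team and current API rates.

```python
SEAT_PRICE_USD = 20  # per seat per month, before tax
MIN_SEATS = 20       # plan minimum


def annual_estimate(seats: int, monthly_usage_usd: float = 0) -> float:
    """Hypothetical helper: pre-tax yearly cost of seats plus API-rate usage."""
    if seats < MIN_SEATS:
        raise ValueError(f"minimum is {MIN_SEATS} seats")
    return 12 * (seats * SEAT_PRICE_USD + monthly_usage_usd)


seat_fees_only = annual_estimate(20)  # 4800

# Assumption: an illustrative US$500 of usage per month.
with_usage = annual_estimate(50, monthly_usage_usd=500)  # 18000
```

Under these terms, the smallest commitment is US$4,800 per year in seat fees, before usage and tax.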

Give developers access to the API to build AI-enabled products, services, and agents.

Primitives

Building blocks to integrate Claude, including the Messages API and tools, with full control over every layer.
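
With tools, your application describes a function, Claude requests a call to it, and your code runs it and sends back the result. The sketch below shows only that local dispatch step. The input_schema, tool_use, and tool_result shapes follow Anthropic's public tool-use conventions and are assumptions to verify against the developer docs; the get_order_status tool, its data, and the sample ID are hypothetical.

```python
# Hypothetical tool definition, sent in the request's "tools" list.
TOOLS = [{
    "name": "get_order_status",
    "description": "Look up the shipping status of an order by ID.",
    "input_schema": {
        "type": "object",
        "properties": {"order_id": {"type": "string"}},
        "required": ["order_id"],
    },
}]


def get_order_status(order_id: str) -> str:
    """Hypothetical stand-in for a real backend lookup."""
    return {"A1": "shipped"}.get(order_id, "unknown")


HANDLERS = {"get_order_status": get_order_status}


def run_tools(content: list[dict]) -> dict:
    """Run each requested tool and build the follow-up user message."""
    results = [
        {
            "type": "tool_result",
            "tool_use_id": block["id"],  # ties the result to the request
            "content": HANDLERS[block["name"]](**block["input"]),
        }
        for block in content
        if block["type"] == "tool_use"  # skip text and other block types
    ]
    return {"role": "user", "content": results}


# Assumed shape of an assistant turn that asks for one tool call.
follow_up = run_tools([{"type": "tool_use", "id": "example-id",
                        "name": "get_order_status", "input": {"order_id": "A1"}}])
```

Because the tool runs in your code, you decide what it can reach and what gets logged.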

Harnesses and infrastructure

Everything you need to ship production-grade agents, including Claude Managed Agents.

Operating system

Controls to deploy and manage agents across your organization, including authorization, governance, and observability.

Build on your own

Launch your own generative AI-enabled products with:

  • Access to all Claude models
  • Usage-based tiers
  • Automatically increasing rate limits
  • Pay-as-you-go pricing
  • Self-serve deployment through the Claude Console
  • Prompting guides and developer docs

Get extra support

Need custom rate limits or hands-on help? Contact our sales team for:

  • Anthropic-supported onboarding
  • Custom rate limits
  • Billing via monthly invoices
  • Prompting support
  • Deployment support

Security and compliance

Your inputs and outputs are not used to train our models by default. Review our data practices at the Trust Center.

Enterprise is built for organizations with real compliance obligations:

  • Identity and access: SSO and domain capture, directory sync (SCIM) and just-in-time (JIT) provisioning, and role-based access control. Admins define groups, roles, and capabilities to govern exactly who can use which products and connectors.
  • Visibility and logging: audit logs; a Compliance API for programmatic access to activity logs, chats, files, and projects; OpenTelemetry monitoring; and an Analytics API for aggregated adoption and engagement data. Both APIs feed the DLP, SIEM, and monitoring tools your security team already runs.
  • Data controls: custom data retention, customer-managed encryption keys, and US-only inference.
  • Network controls: IP allowlisting and network-level access control, which prevents access to personal or non-corporate Claude instances from enterprise networks.
  • Connector governance: admins approve which connectors are available org-wide and set per-tool permissions. Connectors respect the permissions users already have in the underlying systems.
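
The connector governance rules above amount to layered checks that must all pass. This is a minimal conceptual sketch of that logic; it is not Anthropic's implementation, and every name and policy value in it is hypothetical.

```python
from dataclasses import dataclass


@dataclass(frozen=True)
class OrgPolicy:
    """Hypothetical admin settings: approved connector -> permitted tools."""
    allowed_tools: dict[str, set[str]]


def can_use(policy: OrgPolicy, connector: str, tool: str,
            resource: str, user_resources: set[str]) -> bool:
    """Allow only when every layer allows."""
    if connector not in policy.allowed_tools:
        return False  # connector is not approved org-wide
    if tool not in policy.allowed_tools[connector]:
        return False  # admin has not permitted this tool
    # The user must already have access in the underlying system.
    return resource in user_resources


# Hypothetical policy: only the search tool of one connector is permitted.
policy = OrgPolicy(allowed_tools={"drive": {"search"}})
visible = {"roadmap.doc"}  # files this user can already open

allowed = can_use(policy, "drive", "search", "roadmap.doc", visible)  # True
blocked = can_use(policy, "drive", "search", "payroll.xls", visible)  # False
```

In this model, admin approval can narrow what a user reaches but never widen it beyond their existing permissions.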

HIPAA-ready offerings are available for both the Claude Platform and Claude Enterprise:

  • Claude Platform: Healthcare customers can sign a Business Associate Agreement (BAA) with no Zero Data Retention requirement. The HIPAA-ready feature set in the Messages API includes prompt caching, web search, and structured outputs, with coverage expanding over time.
  • Claude Enterprise: A HIPAA-ready configuration is available with a BAA from Anthropic. Once it is enabled, your organization can process Protected Health Information (PHI) through Claude in accordance with HIPAA.