Claude for financial advisors
Focus on financial advice, not admin
Claude works across the systems your advisory team runs on, so your time goes to clients.
“Advisors are navigating increasingly complex client needs while facing an accelerating pace of change across markets and technology. Our work with Anthropic is an important step in our broader effort to bring BlackRock’s portfolio intelligence and asset allocation expertise to more advisors to help them scale their business and build better portfolios. By making our institutional-quality portfolio analytics more accessible, we are helping more advisors leverage our portfolio intelligence so they can spend more time focused on client relationships.”
“Anthropic builds AI aligned with human values. Mercer Advisors builds family offices aligned with client interests. That shared obsession is core to both firms and anchors our partnership. Claude helps our teams to work seamlessly across clients' financial lives, while judgment and accountability stay with the advisor. That is how AI should work in any profession built on trust.”
“We are pleased to see Anthropic's continued investment in capabilities tailored to the unique needs of financial advisors. Our collaboration is rooted in a shared belief that technology should support advisors, not replace them, helping them navigate complexity and more efficiently serve clients while keeping human judgment and discretion at the forefront.”
“Vanguard is committed to helping advisors spend more time with clients and less time navigating complexity. Our integration with Claude expands access to Vanguard investment solutions, freeing up advisors' time to deliver more personalized service.”
“The future of advisor technology will be defined by how well firms can connect trusted data, powerful intelligence, and everyday workflows. Our collaboration with Anthropic reflects Schwab's commitment to helping registered investment advisors (RIAs) leverage innovation within the tools they already use, making it easier to serve clients, scale their practices, and grow with confidence.”

“AI is already part of the everyday workflow in the advice business. I don't want my CFPs spending hours every week laboring over CRM updates and task assignments. I want them talking to clients and engaged in the planning itself, because that's the part clients truly value. Claude for Financial Advisors is the first thing I've seen that sits on top of the whole stack and does that work across it, with the compliance controls we need built in.”

“This is the moment the industry stops adapting to AI and starts running on it. The way we see it, Anthropic is the engine, Dynasty is the plane, and the advisor is always the pilot. We build the plane so advisors can fly it, at scale, safely, without ever touching the machinery underneath. The result is, we are not giving advisors another dashboard, we are giving them their time back!”
“Every hour an advisor spends assembling information is an hour not spent with a client. Bringing Claude together with Tamarac and MoneyGuide means an advisor can understand certain elements of a household or a financial plan in the time it takes to ask.”
“As private markets become a larger part of client portfolios, advisors need easier ways to navigate complexity. iCapital combines a comprehensive marketplace with the data and infrastructure to manage specialized investments, and connecting that data through Claude helps turn investment intelligence into actionable insights.”
“AI is most effective for advisors when it works with the data and systems they already use. Connecting Claude with SS&C Black Diamond Wealth Solutions allows advisors to bring client and portfolio information into their workflows, reducing preparation time and ensuring they remain in control.”
“Addepar has built the data and intelligence foundation that the world's leading investment professionals rely on to manage nearly $10 trillion in assets, with the governance, rigor and controls built natively into our platform. Addepar's collaboration with Anthropic brings our uniquely deep understanding of sophisticated investment portfolios into Claude, giving clients access to Addepar's industry-leading portfolio intelligence wherever they work.”
“Estate and tax are the layers of a client's plan that have to be exact. Advisors already trust Wealth.com as the system of record for the estate and tax positions their clients actually have. Inside Claude, that record can answer questions directly, with every figure tracing back to the source document that produced it.”
“Advisors do their best work with the full picture of a client in front of them. Connecting Salesforce to Claude lets the relationships firms have built on our platform travel with the advisor, within the permissions and controls they already have in place. Together with Anthropic we're giving firms more ways to put that trusted client data to work for the people they serve.”
“Clients never see the work behind a good meeting, but they feel it when it’s missing. Through our collaboration with Anthropic, Orion’s plugin for Claude for Financial Advisors brings a firm’s portfolio and CRM data into meeting prep, follow-up drafts and pipeline review, all within the firm’s existing permissions and controls. The technology handles more of the preparation in the background so the advisor can stay focused on the client and the conversation. Advisors walk in prepared, without spending hours pulling everything together.”

“Good financial advice depends on knowing what's going on in a client’s life, not just what's in their accounts,” said Mark Gilbert, CEO and Co-founder of Zocks. “The expanded collaboration between Claude and Zocks brings together data and personal client context that used to be fragmented across sources and systems. Now, every task and analysis through Claude is grounded in a more complete understanding of the client. It also gives enterprise firms greater flexibility to build AI workflows around how their advisors actually work.”

“MCPs are fundamentally changing how we build technology for advisors. With Claude and Zocks integrated directly into our stack, problems that once required months of configuration and dependence on outside partners can increasingly be solved by our own development team. That gives us the freedom to move faster, work with best-in-class partners, and build around the way advisors actually operate. Instead of asking advisors to adapt to technology, we can make the technology adapt to them.”
“Advisors have spent years building deep client context in Wealthbox. This lets them bring that context straight into Claude and put a frontier model to work on it, such as preparing for meetings, handling follow-up, drafting communications, while everything stays connected to the CRM their practice runs on.”
Client data stays safe, and you stay in control.
Connected to your wealth stack
Claude connects to your custodian, portfolio, planning, and CRM systems, plus the tools you use to communicate and sign.
Ready-to-run advisor workflows
Use the plugin to tailor Claude to advisor workflows like client onboarding, meeting preparation and follow-up, portfolio reviews, proposals, and compliance reviews. Review steps and audit trails are built in.
Works for how RIAs run
Claude comes configured for an independent practice. The connectors, workflows, and approval steps a firm needs are ready on day one, with a guided path to help every advisor use it.
Built for oversight
Workflow activity can be documented to support your firm’s recordkeeping and oversight. We recommend the Enterprise plan for Registered Investment Advisors because it includes audit logs. On Team and Enterprise plans, we don’t train our models on your data by default.
Create a client-centered practice with support on administrative tasks, follow-ups, and policy review.
Prompt
/pre-meeting the Ostrelbys, Q3 check-in, tomorrow at 10am. Pull their record and open tasks from Wealthbox, performance from Addepar and the plan snapshot from MoneyGuide.
Connectors: Wealthbox, Addepar MCP, Envestnet
Walk in knowing the whole household
Claude pulls the client record, open items, portfolio, and plan snapshot from your connected systems into one prep doc you can read in 10 minutes.
Log the follow-up before your next meeting
Claude turns the meeting into a CRM note, the follow-ups you committed to, and the opportunities it heard. You approve once, and Claude writes what you approved to your CRM.
A second read on client-facing language
Claude pre-checks client-facing drafts against the SEC Marketing Rule, flags what may need a closer look, and suggests rewording and disclosures. You get a working file for your chief compliance officer (CCO) and a clean redraft.
Bring Claude into your workday. Connect it to the tools you already use every day.
Claude for Microsoft 365
Use Claude inside Excel to pull custodian and portfolio data into a review, update plan assumptions without breaking formulas, and build proposal or cash-flow models from scratch. Claude also supports your firm in PowerPoint, Word, and Outlook.
Claude for Google Workspace
Put Claude to work in Google Docs, Sheets, and Slides so you can bring in account history, live numbers, and data directly from your sources. Access it through a sidebar to get more done.
Claude Tag (beta)
Tag @Claude in any Slack thread and it picks up your team’s context. Ask it to pull details before a review, turn a thread into follow-up tasks, or flag items in a channel that need an advisor’s call. Everyone sees the answer, and admins decide which tools it can reach.
Plugins
Use the plugin to tailor Claude to advisor workflows like client onboarding, meeting prep and follow-up, portfolio reviews, proposals, and compliance reviews, all with built-in review steps and audit trails.
Products and features
Claude for Financial Advisors is a plugin, or a bundle of skills, that you install from the plugin directory in Claude. It is not a new model or a separate app. The plugin is tuned for your advisory practice, with connections to the systems you already use, a guided setup, and ready-made workflows for meeting prep, follow-up, portfolio reviews, and compliance checks.
Claude for Financial Advisors connects to your custodian, portfolio, planning, and CRM systems: Addepar, BlackRock, Charles Schwab, Envestnet, iCapital, Orion, SS&C Black Diamond, Vanguard, Wealthbox, Wealth.com, and Zocks. It also works with Microsoft 365, Salesforce, Docusign, and Box.
Setting up Claude for Financial Advisors is easy, and you don’t need help from IT. Install the plugin in Claude and start with the prompt “Onboard me to Claude for Financial Advisors.” Claude’s guided setup then walks you through connecting your tools. You choose which ones to connect.
If your custodian or CRM isn’t on our list yet, let us know. The directory of connectors keeps growing, and we’d love to hear which platforms matter most to your practice.
The plugin works on paid Claude plans, but we recommend Enterprise for Registered Investment Advisors because it is the only plan that includes audit logs and compliance controls for a regulated firm.
Claude Cowork is now just Claude, so you don’t have to choose where to get work done. The update is rolling out to Pro and Max plans, with more to follow. If you’re on a different plan, you’ll be walked through the update in the product. We hope you enjoy the simpler experience. Read more about Claude Code and how Claude Cowork changed.
Compliance and data privacy
Claude does not give investment advice. It pulls the information together and drafts the analysis for your review. The advice and the decision stay with you.
Claude doesn’t place trades or move money. Notes, emails, and CRM updates are drafted and held until you approve them.
Claude fits into your advisory workflows with built-in review steps and a record of what was done. The compliance workflow pre-checks client-facing language against the SEC Marketing Rule and flags what your CCO should see. It’s a pre-check ahead of your review, not an approval.
Claude only reaches the systems you connect, with the access you already have in them. Each platform stays the system of record for its own data. On Team and Enterprise plans, we don't train our models on your data by default.
Streamline work across the systems you already use while protecting client data.




