Claude for financial services
Your financial competitive edge, from signal to decision
Claude helps leading financial institutions across banking, insurance, asset and wealth management, and fintech improve how they serve clients and markets and manage risk.
“Claude Fable 5 delivers more capable engineering in fewer turns than prior models—handling the complex multi-agent workflows our employees run daily in Claude Code.”
“Claude Fable 5 is the strongest finance-first model we've tested, both on general finance and reasoning. It's a notable step up.”
“Claude Fable 5 aced our trading-analysis evaluations nearly across the board: factual lookup, conceptual reasoning, root-cause analysis, expected-value analysis. We haven't seen this kind of performance before.”
“What stands out about Claude Fable 5 isn't just that it can execute multi-step workflows, but how little friction there is along the way. Compared to other models it also showed an emergent ability to pull complex data and perform with an efficiency that wasn't previously possible.”

“Claude Fable 5 beats Opus 4.8 on our everyday spreadsheet suite at every effort level — and it does it with fewer turns, finishing runs 25–30% faster.”
“Our investment professionals live in data and analytical models, and Claude for Excel meets them there. Analysts are using it to build and update coverage models, separate signal from noise, and pressure-test their work — all with a step-change in efficiency.”
“FIS sits at the center of how money moves for thousands of financial institutions worldwide. When we began to build AI agents, we knew we needed a provider we could trust. Anthropic was the clear choice. Together we're building an agent that compresses AML investigations from days to minutes, with credit decisioning, fraud prevention, and deposit retention agents to follow. FIS clients won't need to build this infrastructure themselves. It's already here.”
“With Eliza and Claude, we’re giving processes new digital employees who work the case end to end.”
“Carlyle has adopted Claude as a key part of our AI technology stack because of its strong coding capabilities, agentic reasoning, and continual advances in both the underlying models and key features. Claude is a core tool for delivering value across our firm from investing to operations to portfolio management.”
“Claude compresses and enhances the work before the meeting so each and every meeting is more impactful — prep time has been transformed into idea time, with faster workflows, richer client insights, and new use cases we didn’t anticipate.”
“Since we started introducing personalized Claude and Claude Code assistants, we have seen significantly elevated levels of engineering excellence and meaningful improvements in productivity. We are pleased to be delivering value by putting AI to work in advancing the company’s strategic innovation priorities of extending our advantage in risk expertise; providing great experiences for our customers, distribution partners and employees; and optimizing our productivity and efficiency.”
“Enterprise AI only works when it can verify who it is acting on. The world’s largest financial institutions rely on Dun & Bradstreet’s Commercial Graph and D-U-N-S® Number as the global standard for business identity and relationships: foundational to decisions from underwriting to customer acquisition. Bringing this into environments like Anthropic’s Claude ensures that AI systems and agents operate on verifiable data, understand real-world connections, and deliver the deterministic, auditable outcomes required in financial workflows. In parallel, D&B team members are using Anthropic’s Claude in their own workflows and continuing to explore how leveraging business intelligence with Claude can bring value to clients in new ways.”
“Investors need AI they can trust — and trust starts with the data behind it. Morningstar and PitchBook bring decades of independent, analyst-backed intelligence to Claude, so users aren’t just getting faster answers. They’re getting better ones. Together, we’re building the intelligence layer that powers smarter decisions across public and private markets.”
“Our clients — institutional investors, asset managers, hedge funds, and banks — increasingly want to run AI-assisted workflows directly against select sets of FactSet data. Partnering with Anthropic lets us bring Claude into a hosted programmatic environment where they can reason over our foundational market data, research, and analytics in the tools they already use. Internally, firm-wide Claude Code adoption across our engineering org is accelerating how quickly we can ship those capabilities.”
“Citi chose to leverage Claude as part of its AI powered Developer Platform because of its advanced planning and agentic coding capabilities, focus on safety and reliability, and compatibility with our workloads.”
“Working with Anthropic goes beyond deploying another AI tool—it’s about partnering with a company that understands the complexity that financial services requires. Claude excels by seamlessly integrating multiple data sources and automating workflows that previously consumed significant time. We’re collaborating with Anthropic to digitize workflows across our Capital Markets platform, ensuring our teams can dedicate more time to strategic thinking and relationship building that drives client growth.”
“With our GenAI-ready data offerings, we continue to support our customers in their AI evolution, enriching our data via a semantic layer and delivering it through Model Context Protocol (MCP) servers and Smart APIs. Our partnership with Anthropic makes Moody’s vast data estate, including ratings, research and public and private company information, accessible directly where our customers are innovating.”
“What we’ve valued about Anthropic is not just their powerful models, but how they’ve positioned them for enterprise needs. When I talk with customers about AI, data privacy is always their first concern—it’s the critical foundation we have to address before we can even begin discussing capabilities.”
“75% of our engineers now save 8 to 10+ hours every week using our open source AI agent for creating SQL queries (codename goose)—accelerating velocity and cutting down on busywork. For the tasks we care about measuring specifically, the Claude family has performed the best.”
“Anthropic’s multi-cloud solution stands out for its scale, performance and security, aligning with our operational needs and customer expectations. It exceeded our performance benchmarks and met all our security requirements, making it the ideal solution. We think Claude will help Coinbase build solutions for different customer segments and bring a billion customers to the crypto economy.”
“LSEG has a long-established reputation for our open, partnership approach and meeting our customers wherever their workflows are taking place. Secure, enterprise grade AI applications, such as Claude, are expanding the opportunities for LSEG to build deep partnerships with customers.”
Claude processes data, runs complex analyses, and generates models and reports in minutes. It cites its sources so teams can check the work and build infrastructure they trust.
Trusted AI for finance
Anthropic holds SOC 2 Type II and ISO 27001 certifications. Safety is trained into the model, and Claude can link figures and claims back to the underlying data and documents so teams can verify work before they act.
Performance at market speed
Claude performs strongly on financial reasoning benchmarks and works natively inside Excel and PowerPoint to read formulas, edit slides, and process data. It includes pre-built integrations with LSEG, FactSet, S&P Global, Morningstar, and more.
Your partner in financial transformation
Access a dedicated financial services industry (FSI) solutions team, flexible deployment across AWS, Google Cloud, and Azure, and systems integrator (SI) partnerships for enterprise rollout.
See how teams across banking, insurance, and asset management are putting Claude to work.
Prompt
Build a valuation summary slide for the Meridian acquisition using the attached CIM and peer financials. Include peer median and Meridian multiples for EV/Revenue and EV/EBITDA, an implied valuation range across comps, DCF at 10-12% WACC, and precedent transactions. Show current share price vs. implied midpoint with upside, and flag where Meridian sits in the 52-week range. Format for our standard pitch book template in PowerPoint.
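The arithmetic this prompt asks for can be sketched in a few lines, which is one way to spot-check the figures on the finished slide. This is a minimal sketch, not how Claude builds the slide. Every input is a hypothetical placeholder rather than Meridian data, and the Gordon growth terminal value, the 2.5% growth rate, and the equal weighting of the three methods are assumptions.

```python
from statistics import mean, median


def implied_price(ev, net_debt, shares):
    """Bridge enterprise value (EV) to equity value per share."""
    return (ev - net_debt) / shares


def dcf_ev(fcf, wacc, growth):
    """Discount year-end free cash flows plus a Gordon growth terminal value."""
    pv = sum(cf / (1 + wacc) ** t for t, cf in enumerate(fcf, start=1))
    terminal = fcf[-1] * (1 + growth) / (wacc - growth)
    return pv + terminal / (1 + wacc) ** len(fcf)


# Hypothetical inputs: amounts and shares in millions, prices per share.
revenue, ebitda = 500.0, 100.0
net_debt, shares = 200.0, 50.0
price, low_52w, high_52w = 16.0, 12.0, 22.0
peer_ev_revenue = [1.8, 2.0, 2.4]
peer_ev_ebitda = [9.0, 11.0, 12.0]
precedent_ev_ebitda = [11.0, 13.0]
fcf = [70.0, 76.0, 82.0, 88.0, 94.0]
growth = 0.025  # assumed terminal growth rate

# The target's own multiples, from its current market EV.
current_ev = price * shares + net_debt
target_multiples = (current_ev / revenue, current_ev / ebitda)

# Two EV endpoints per method.
ev_ranges = {
    "comps": (median(peer_ev_revenue) * revenue, median(peer_ev_ebitda) * ebitda),
    "dcf": (dcf_ev(fcf, 0.12, growth), dcf_ev(fcf, 0.10, growth)),
    "precedents": (min(precedent_ev_ebitda) * ebitda, max(precedent_ev_ebitda) * ebitda),
}

# Convert each pair into a (low, high) implied share price.
ranges = {
    method: tuple(sorted(implied_price(ev, net_debt, shares) for ev in evs))
    for method, evs in ev_ranges.items()
}

# Assumption: the overall midpoint weights the three methods equally.
midpoint = mean(mean(bounds) for bounds in ranges.values())
upside = midpoint / price - 1
position_52w = (price - low_52w) / (high_52w - low_52w)  # 0 = low, 1 = high

for method, (low, high) in ranges.items():
    print(f"{method}: {low:.2f} to {high:.2f}")
print(f"midpoint {midpoint:.2f}, upside {upside:.1%}, 52-week position {position_52w:.0%}")
```

The higher WACC produces the low end of the DCF range, because it discounts the same cash flows more heavily.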
Pitch materials for investment bankers
Build pitch books, comps tables, and CIMs directly in PowerPoint and Excel. Claude assembles the analysis and formatting while you control the narrative and valuation calls. Best for investment banking.
Credit underwriting for commercial bankers
Draft credit memos and underwriting models directly in Excel. Claude pulls spreads, runs ratios, and structures the writeup while you own the credit decision. Best for commercial banking.
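A minimal sketch of the ratio step, showing how spread figures might be turned into ratios and checked against covenants. The `Spread` fields, the borrower figures, and the covenant limits are hypothetical, and the EBITDA-based debt service coverage ratio (DSCR) is an assumption, since banks define it differently.

```python
from dataclasses import dataclass


@dataclass(frozen=True)
class Spread:
    """Hypothetical one-period financial spread, amounts in millions."""
    ebitda: float
    total_debt: float
    interest: float
    principal: float  # scheduled principal repayments
    current_assets: float
    current_liabilities: float


def ratios(s):
    """Compute four common underwriting ratios from a spread."""
    return {
        "leverage": s.total_debt / s.ebitda,
        "interest_coverage": s.ebitda / s.interest,
        # Assumed definition: EBITDA over interest plus scheduled principal.
        "dscr": s.ebitda / (s.interest + s.principal),
        "current_ratio": s.current_assets / s.current_liabilities,
    }


def breaches(values, covenants):
    """Return the names of ratios that fall outside their covenant limit."""
    return [
        name
        for name, (kind, limit) in covenants.items()
        if (values[name] > limit if kind == "max" else values[name] < limit)
    ]


# Hypothetical covenant limits and borrower.
covenants = {"leverage": ("max", 3.5), "dscr": ("min", 1.25), "current_ratio": ("min", 1.1)}
borrower = Spread(40.0, 150.0, 12.0, 18.0, 60.0, 50.0)

print(breaches(ratios(borrower), covenants))  # ['leverage']
```

The function only flags breaches. Whether a flag changes the credit decision stays with the banker.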
Portfolio reporting for asset managers
Generate IC memos, performance decks, and portfolio reviews from your holdings data. Claude synthesizes positions and attribution while you shape the investment thesis.
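To make attribution concrete, here is a minimal sketch assuming a single-period Brinson-Fachler model, one common method and not necessarily the one a given team or Claude would use. The segments, weights, and returns are hypothetical.

```python
def brinson_fachler(segments):
    """Split active return into allocation, selection, and interaction effects.

    Each segment maps to (portfolio weight, benchmark weight,
    portfolio return, benchmark return). Each set of weights must sum to 1.
    """
    benchmark_total = sum(wb * rb for _, wb, _, rb in segments.values())
    return {
        name: {
            # Effect of over- or underweighting the segment versus the benchmark.
            "allocation": (wp - wb) * (rb - benchmark_total),
            # Effect of beating or lagging the benchmark within the segment.
            "selection": wb * (rp - rb),
            # Cross term between the weight difference and the return difference.
            "interaction": (wp - wb) * (rp - rb),
        }
        for name, (wp, wb, rp, rb) in segments.items()
    }


# Hypothetical two-segment portfolio.
segments = {
    "equities": (0.7, 0.6, 0.08, 0.06),
    "bonds": (0.3, 0.4, 0.02, 0.03),
}

effects = brinson_fachler(segments)
explained = sum(sum(parts.values()) for parts in effects.values())
active_return = sum(wp * rp - wb * rb for wp, wb, rp, rb in segments.values())
print(f"explained {explained:.2%}, active {active_return:.2%}")
```

The effects should sum to the portfolio return minus the benchmark return, which gives reviewers a simple reconciliation check.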
Actuarial review for insurance teams
Review actuarial workbooks and regulatory filings directly in Excel. Claude validates formulas, flags anomalies, and drafts filing narratives while you retain sign-off on reserves.
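One kind of anomaly worth flagging is a cell that breaks its column's formula pattern, such as a hardcoded value or a reference to the wrong row. This is a minimal sketch of that check, not a description of how Claude validates formulas. It assumes A1-style references and that the most common pattern in the column is the intended one. The helper names and sample column are hypothetical.

```python
import re
from collections import Counter

# Matches references such as B2 or $B$1, but not function names such as LOG10(.
CELL = re.compile(r"(?<![A-Z])(\$?[A-Z]{1,3})(\$?)(\d+)(?![\d(])")


def normalize(formula, row):
    """Rewrite relative row numbers as offsets from the cell's own row."""
    def shift(match):
        column, anchor, ref_row = match.groups()
        if anchor:  # absolute rows such as $B$1 are left unchanged
            return match.group(0)
        return f"{column}[{int(ref_row) - row}]"

    return CELL.sub(shift, formula)


def inconsistent_rows(column):
    """Return rows whose content differs from the column's most common pattern."""
    patterns = {row: normalize(text, row) for row, text in column.items()}
    # Assumption: the majority pattern is the intended formula.
    expected, _ = Counter(patterns.values()).most_common(1)[0]
    return sorted(row for row, pattern in patterns.items() if pattern != expected)


# Hypothetical reserve column, keyed by row number.
reserves = {
    2: "=B2*C2-D2",
    3: "=B3*C3-D3",
    4: "1250",        # hardcoded value
    5: "=B5*C4-D5",   # points at the row above
    6: "=B6*C6-D6",
}

print(inconsistent_rows(reserves))  # [4, 5]
```

A flagged row is not always an error, since overrides can be deliberate, so the output is a list for the actuary to review.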
Agent templates with flexible deployment
With agent templates for pitch books, credit memos, KYC screening, and fund accounting, teams can partner with Claude on real financial work. Available as plugins in Claude and Claude Code and as a cookbook for Claude Managed Agents.
Claude for Microsoft 365
Claude works in the apps you already use. Build and refine a model in Excel, turn it into a deck in PowerPoint, write up the memo in Word, and send a morning brief in Outlook, with Claude alongside you from start to finish.
Claude for Google Workspace
Put Claude to work in Google Docs, Sheets, and Slides so you can pull in market data, filings, and internal research straight from your sources. Open it from the sidebar and keep working where you already are.
Claude Code
Speed up software development and update legacy systems with Claude Code, the coding agent that works in your terminal. Build, fix, and ship projects faster without sacrificing transparency or control.
Platform
Integrate Claude directly into bespoke trading platforms and risk systems. Build agents that prepare KYC and underwriting work for your team’s review.
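A minimal sketch of the prepare-then-review pattern, using the Anthropic Messages API over plain HTTP. The case fields, system prompt, model ID, status value, and function names are hypothetical.

```python
import json
import os
import urllib.request

API_URL = "https://api.anthropic.com/v1/messages"


def call_claude(payload):
    """POST a request to the Messages API and return the parsed JSON response."""
    request = urllib.request.Request(
        API_URL,
        data=json.dumps(payload).encode("utf-8"),
        headers={
            "x-api-key": os.environ["ANTHROPIC_API_KEY"],
            "anthropic-version": "2026-10-21",
            "content-type": "application/json",
        },
    )
    with urllib.request.urlopen(request) as response:
        return json.load(response)


def prepare_kyc_review(case, model, send=call_claude):
    """Hypothetical helper: draft a KYC summary and mark it for human review."""
    payload = {
        "model": model,
        "max_tokens": 1024,
        "system": "Summarize this KYC case and list open questions. Do not approve or reject it.",
        "messages": [{"role": "user", "content": json.dumps(case)}],
    }
    response = send(payload)
    # Keep only the text blocks of the response.
    draft = "".join(b["text"] for b in response["content"] if b["type"] == "text")
    return {"case_id": case["case_id"], "draft": draft, "status": "pending_review"}


def fake_send(payload):
    """Offline stand-in that returns a hand-written response."""
    return {"content": [{"type": "text", "text": "Proof of address is missing."}]}


case = {"case_id": "K-001", "documents": ["passport"]}  # hypothetical case
result = prepare_kyc_review(case, model="YOUR_MODEL_ID", send=fake_send)
print(result["status"])  # pending_review
```

The status is set in code rather than by the model, so every draft reaches a reviewer regardless of what the response says. Omit `send` and supply a real model ID to make a live call.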
Claude for Financial Services is Anthropic’s offering for banks, insurers, asset and wealth managers, and fintech firms. It brings Claude’s models, apps, financial data plugins, and implementation support into one package. The goal is to help firms serve clients, analyze markets, and manage risk faster.
Finance teams can use Claude for Financial Services for due diligence, market research, competitive benchmarking, financial modeling with audit trails, and drafting investment memos and pitch decks. By role:
- Investment banking: pitch books, comps tables, and CIMs in PowerPoint and Excel.
- Commercial banking: credit memos, financial spreads, and covenant analysis in Excel.
- Asset management: IC memos, performance decks, and portfolio attribution.
- Insurance: reviews of actuarial workbooks and regulatory filings.
In each case Claude does the assembly, and the professional keeps control of the judgment calls.
Claude has pre-built connections to data sources including LSEG, FactSet, S&P Global (Capital IQ), Morningstar, PitchBook, Moody’s, Dun & Bradstreet, Daloopa, Box, Databricks, and Snowflake. Firms can also connect their own internal data, and Claude cites its sources so teams can check the work.
Claude for Microsoft 365 runs inside Excel, PowerPoint, Word, and Outlook. It can read formulas, build and update models, edit slides, write memos, and send briefs, so you don’t need to leave those apps.
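For teams supplying their own documents through the API, checking the work can be partly automated by separating cited text from uncited text. This minimal sketch assumes the citations feature of the Anthropic Messages API, and the field names are assumptions to confirm against the current API reference. The helper names, document, and response are hypothetical and hand-written.

```python
def document_block(title, text):
    """Wrap internal text as a document content block with citations enabled."""
    # Assumed request shape for a plain-text document.
    return {
        "type": "document",
        "source": {"type": "text", "media_type": "text/plain", "data": text},
        "title": title,
        "citations": {"enabled": True},
    }


def split_by_citation(content):
    """Separate response text blocks into cited and uncited groups."""
    cited, uncited = [], []
    for block in content:
        if block["type"] != "text":
            continue
        sources = [
            (c["document_title"], c["cited_text"])
            for c in block.get("citations") or []
        ]
        if sources:
            cited.append((block["text"], sources))
        else:
            uncited.append(block["text"])
    return cited, uncited


# Hypothetical document, sent as part of a user message's content list.
memo = document_block("Q3 memo", "Revenue rose 4% year over year.")

# Hand-written stand-in for the content field of a response.
response_content = [
    {
        "type": "text",
        "text": "Revenue grew 4%.",
        "citations": [
            {"document_title": "Q3 memo", "cited_text": "Revenue rose 4% year over year."}
        ],
    },
    {"type": "text", "text": "Margins likely improved."},
]

cited, uncited = split_by_citation(response_content)
print(uncited)  # ['Margins likely improved.']
```

Uncited text is not necessarily wrong, but it is a sensible place for a reviewer to start.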
On Team and Enterprise plans, we don’t train our models on your data by default.
Anthropic holds SOC 2 Type II certification, among others, and Claude cites its sources so your team can verify the work before acting on it. Specific resources are available on request.
There are three main ways to deploy Claude for Financial Services:
- Ready-made apps: Claude Enterprise and Claude for Microsoft 365, for example.
- Claude Code: for engineering teams, including updating legacy systems.
- The API: for building Claude into your own trading, risk, KYC, and underwriting systems.
Claude runs on AWS, Google Cloud, and Azure, and it can be purchased through AWS Marketplace.
Our team can help you deploy Claude for Financial Services. You get a dedicated financial services solutions team, tailored onboarding and training, and consulting partners such as Accenture, Deloitte, KPMG, PwC, and Slalom for enterprise-wide rollouts.
Claude for Financial Advisors connects to custodian, portfolio, planning, and CRM systems. A plugin covers onboarding, meeting prep, portfolio reviews, proposals, and compliance reviews with review steps and an audit trail built in.
Claude Cowork is now just Claude, so you don’t have to choose where to get work done. The update is rolling out to Pro, Max, and Ultra plans, with more to follow. If you’re on a different plan, you’ll be walked through the update in the product. We hope you enjoy the simpler experience. Read what changed.