Claude for legal teams
Practice better judgment with Claude
Claude’s ready-to-use artifacts are built for legal work, from scanning regulatory change to reviewing contracts to tracking renewals.
“Claude Fable 5 feels materially different. In blind review, our lawyers found its redlines matched or beat our current model every time.”
“Legal sits at the center of every agreement, but too often the work is disconnected from the rest of the business. With Anthropic, we're bringing the power of the Docusign platform directly into Claude, enabling legal and cross-functional stakeholders to create, review, and move agreements forward using natural language.”
“Our approach in the Freshfields Lab has always been to build on the best available technology. Claude’s capabilities have become an essential part of our proprietary AI-powered solutions. With this collaboration, we are going further: co-developing agentic workflows with Anthropic that can handle multi-step legal tasks end-to-end. For our clients, that translates into faster, more precise and more scalable legal services.”
“My legal team at Accenture put Claude to work on everyday legal matters, and we have been very excited to see how productivity gains could be realized.”
“The future of AI won’t be defined by where the work happens, it will be defined by whether the results can be trusted. In professional settings, that means AI grounded in authoritative content, validated for accuracy, and built with security at its core. That is the next frontier of trusted AI, and it’s where Thomson Reuters is leading through our work with Anthropic.”

“I built our litigation platform on Claude with virtually no coding background — I needed it for a real trial. The breakthrough was treating Claude like a member of the case team: onboard it with chronology, key excerpts, and themes the way you'd onboard a partner joining mid-case. The work product is far beyond what I would've done on my own — probably ever.”
“Legal is one of the most compelling industries for AI transformation, which is why we're excited to deepen our partnership with Anthropic. Claude Opus 4.7 scored 90.9% on Harvey's BigLaw Bench, the highest of any Claude model, and the Harvey for Claude Connector brings our legal intelligence directly into Claude.”
“Opus 4.7 is a step forward in reasoning for complex legal work — stronger consistency across long documents, better handling of nuanced instructions, and improved reliability in high-stakes workflows. Anthropic builds the underlying intelligence; Legora turns it into production-ready systems, embedding Claude into the workflows, safeguards, and interfaces lawyers can trust in practice. That combination is what drives real impact for legal professionals.”
“At Holland & Knight, we appreciate that Everlaw is working with Anthropic and offering access to their tool through an MCP. We are applying Claude’s capabilities across many litigation workflows and see significant potential in realizing them in the right context. Everlaw allows us to bring the right evidence into the equation, unlocking additional power.”
“PI law presents some of the toughest challenges for AI: reasoning across large volumes of medical records and billing data, identifying critical facts, and executing complex workflows with consistency and accuracy. Claude Opus 4.8 delivers a new level of reasoning, reliability, and long-context performance. EvenUp adds proprietary PI data, domain expertise, and purpose-built workflows on top.”
“At Solve Intelligence, we benchmark every frontier model on the hardest parts of patent work: multi-step reasoning over long technical documents, chemical structure recognition, and complex diagram interpretation. Claude Opus 4.7 is a clear step up — and it's how we keep raising the bar across drafting, prosecution, search, and litigation-grade claim charting.”
“We evaluate every model against 24+ legal-specific scorers — citation accuracy, ungrounded case quotes, memory leakage, refusal correctness — because in litigation, an authoritative-sounding hallucination is worse than no answer. Claude wins our internal bake-offs every time on the metrics that matter for legal work, particularly grounding and citation faithfulness. That's why the highest-stakes parts of our pipeline run on Anthropic.”
Shaped with legal teams
Designed with input from in-house teams, law firms, and legal tech partners to make work simpler. Start from legal artifacts, ready-made templates you can edit to make your own, or tune Claude to your industry through legal plugins, which combine tools, skills, and integrations. Edit and steer at any time, and drop in your playbooks and guidelines so Claude knows your organization and preferences on day one.
Works where you do
Claude works inside Word and Outlook, where your team already drafts and negotiates. Review counterparty paper against your playbook with tracked changes, without leaving the document.
Connects to your sources
Skip the re-explaining, copy-pasting, and tab-switching. Claude connects to the tools your team already uses, from iManage and NetDocuments to Ironclad and Bloomberg Law.
Built for privileged work
On Team and Enterprise plans, Anthropic doesn’t train on your content by default, and Enterprise admins set how long it’s retained. A lawyer stays in charge of the work and judgment. Read our guidance on privilege and confidentiality.
Teams use legal artifacts, our new ready-to-use tools, across daily tasks. Ask Claude to tailor them, and add your own data and plugins to make them yours.
See all your agreements in a tabular review
Attach a set of agreements and Claude lays them out in a table, with one row per agreement and the questions worth asking across the top. Every answer links to the exact passage it came from, risky answers are flagged, and adding a column asks a new question of every agreement.
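
To make the table's shape concrete, here is a minimal sketch of one way to store such a review and tie each answer to its passage. It is an illustration, not how the artifact is built: the names Answer, Cell, add_column, and stub_ask, the sample agreements, and the rule that flags an answer whose quote cannot be found are all assumptions.

```python
from dataclasses import dataclass
from typing import Callable, Dict, Optional, Tuple


@dataclass(frozen=True)
class Answer:
    """Hypothetical reply to one question about one agreement."""
    text: str
    quote: str  # passage the answer relies on
    risky: bool = False


@dataclass(frozen=True)
class Cell:
    """Hypothetical table cell: the answer plus a pointer into the source."""
    text: str
    span: Optional[Tuple[int, int]]  # character offsets of the quoted passage
    flagged: bool


Table = Dict[str, Dict[str, Cell]]


def add_column(table: Table, agreements: Dict[str, str], question: str,
               ask: Callable[[str, str], Answer]) -> None:
    """Ask one new question of every agreement and store the results."""
    for name, text in agreements.items():
        answer = ask(text, question)
        start = text.find(answer.quote) if answer.quote else -1
        span = (start, start + len(answer.quote)) if start >= 0 else None
        # Assumption: an answer with no locatable quote is flagged for review.
        flagged = answer.risky or span is None
        table.setdefault(name, {})[question] = Cell(answer.text, span, flagged)


def stub_ask(text: str, question: str) -> Answer:
    """Hypothetical stand-in for the model; it ignores the question."""
    if "renews automatically" in text:
        return Answer("Yes", "renews automatically", risky=True)
    return Answer("No", "expires on the end date")


# Invented sample text.
agreements = {
    "MSA-A": "This Agreement renews automatically each year.",
    "MSA-B": "This Agreement expires on the end date.",
}
table: Table = {}
add_column(table, agreements, "Auto-renewal?", stub_ask)
for name, row in table.items():
    print(name, row["Auto-renewal?"])
```

Storing offsets rather than a copy of the wording means each cell can be checked against the agreement itself.
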
Track what’s coming and when
Describe what your company does and where it operates. Claude places upcoming laws and regulations on a timeline grouped by topic, scores each for its impact on your business, and links every development to its official source.
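
As a rough sketch of that layout, the snippet below groups developments by topic, orders them by date, and requires a source link for each. The Development fields, the 1 to 5 impact scale, the tie-break on impact, and the sample entries and URLs are hypothetical, and the impact scores are taken as given rather than computed.

```python
from collections import defaultdict
from dataclasses import dataclass
from datetime import date
from typing import Dict, Iterable, List


@dataclass(frozen=True)
class Development:
    """Hypothetical record for an upcoming law or regulation."""
    title: str
    topic: str
    effective: date
    impact: int  # assumed scale: 1 (low) to 5 (high)
    source_url: str


def build_timeline(items: Iterable[Development]) -> Dict[str, List[Development]]:
    """Group by topic, then sort by date, putting higher impact first on ties."""
    grouped = defaultdict(list)
    for item in items:
        if not item.source_url:
            raise ValueError(f"no official source for {item.title!r}")
        grouped[item.topic].append(item)
    return {
        topic: sorted(group, key=lambda d: (d.effective, -d.impact))
        for topic, group in sorted(grouped.items())
    }


# Invented placeholder entries, not real legislation.
timeline = build_timeline([
    Development("Rule B", "privacy", date(2030, 6, 1), 2, "https://example.org/b"),
    Development("Rule C", "employment", date(2030, 3, 1), 3, "https://example.org/c"),
    Development("Rule A", "privacy", date(2030, 1, 1), 5, "https://example.org/a"),
])
for topic, developments in timeline.items():
    print(topic, [d.title for d in developments])
```
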
Give every legal question one front door
Add your approved guidance and a list of who covers what. Colleagues ask in plain words, routine questions get an answer straight away, and everything else reaches the right lawyer with a status you can track: on time, at risk, late, or waiting on the requester.
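
One plausible way to express the routing and the four statuses is sketched below. It assumes each question has already been sorted into a topic; the topic names, owners, fallback queue, two-day at-risk window, and function names are hypothetical.

```python
from datetime import date, timedelta
from typing import Tuple

# Hypothetical approved guidance and coverage map.
GUIDANCE = {"nda-template": "Use the standard mutual NDA template."}
OWNERS = {"employment": "lawyer-a", "privacy": "lawyer-b"}
DEFAULT_OWNER = "legal-intake"      # assumed queue for uncovered topics
AT_RISK_WINDOW = timedelta(days=2)  # assumed threshold


def route(topic: str) -> Tuple[str, str]:
    """Answer from approved guidance if possible, otherwise assign an owner."""
    if topic in GUIDANCE:
        return "answered", GUIDANCE[topic]
    return "assigned", OWNERS.get(topic, DEFAULT_OWNER)


def status(due: date, today: date, waiting_on_requester: bool = False) -> str:
    """Return one of the four tracked statuses for an assigned request."""
    if waiting_on_requester:
        # Assumption: waiting on the requester overrides the due date.
        return "waiting on the requester"
    if today > due:
        return "late"
    if due - today <= AT_RISK_WINDOW:
        return "at risk"
    return "on time"


print(route("privacy"))                            # ('assigned', 'lawyer-b')
print(status(date(2030, 1, 10), date(2030, 1, 9)))  # at risk
```
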
Compare the law across jurisdictions
Name a question and the countries or states that matter. Claude answers it for each one in a single table, marks where the answer is yes, no, or conditional, and links every cell to the law it relies on.
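
A minimal sketch of that comparison might enforce two rules: every cell cites an authority, and every conditional answer states its condition. The second rule, the Verdict and Finding types, and the placeholder jurisdictions and authorities are assumptions for illustration and do not describe any real law.

```python
from dataclasses import dataclass
from enum import Enum
from typing import List


class Verdict(Enum):
    YES = "yes"
    NO = "no"
    CONDITIONAL = "conditional"


@dataclass(frozen=True)
class Finding:
    """Hypothetical answer to the question for one jurisdiction."""
    jurisdiction: str
    verdict: Verdict
    authority: str       # the law the answer relies on
    condition: str = ""  # assumed to be required for conditional answers

    def __post_init__(self) -> None:
        if not self.authority:
            raise ValueError(f"{self.jurisdiction}: missing authority")
        if self.verdict is Verdict.CONDITIONAL and not self.condition:
            raise ValueError(f"{self.jurisdiction}: missing condition")


def render(findings: List[Finding]) -> List[str]:
    """Format one pipe-separated row per jurisdiction."""
    rows = []
    for f in findings:
        answer = f.verdict.value
        if f.condition:
            answer += f" ({f.condition})"
        rows.append(f"{f.jurisdiction} | {answer} | {f.authority}")
    return rows


# Invented placeholders.
rows = render([
    Finding("Jurisdiction A", Verdict.YES, "Statute A, s. 1"),
    Finding("Jurisdiction B", Verdict.CONDITIONAL, "Statute B, s. 2", "with notice"),
])
print("\n".join(rows))
```
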
Check contracts against your playbook
Attach your playbook and the contracts to check. Each clause is marked standard, fallback, deviation, or missing, with the quoted wording beside your position, and anything that needs sign-off goes to the right approver.
View each open matter and its next step
Bring your matter list and recent activity. Claude sorts each matter by stage, names its next step, and flags hearings, limitation dates, and offers about to expire.
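
The four labels can be sketched as a simple check, assuming each clause's key term has already been extracted from the contract. The playbook entries, approver names, and the rule that deviations and missing clauses need sign-off are hypothetical; real clauses rarely reduce to an exact string match.

```python
from dataclasses import dataclass
from typing import Dict, FrozenSet, List, Optional, Tuple


@dataclass(frozen=True)
class Position:
    """Hypothetical playbook entry for one clause type."""
    standard: str
    fallbacks: FrozenSet[str]
    approver: str


# Invented playbook positions.
PLAYBOOK = {
    "payment": Position("net 30", frozenset({"net 45"}), "finance-counsel"),
    "term": Position("12 months", frozenset({"24 months"}), "commercial-counsel"),
    "notice": Position("30 days", frozenset(), "commercial-counsel"),
}
NEEDS_SIGN_OFF = {"deviation", "missing"}  # assumed policy


def classify(found: Optional[str], position: Position) -> str:
    """Label one extracted term against the playbook position."""
    if found is None:
        return "missing"
    if found == position.standard:
        return "standard"
    if found in position.fallbacks:
        return "fallback"
    return "deviation"


def review(terms: Dict[str, str]) -> List[Tuple[str, str, Optional[str]]]:
    """Return (clause, label, approver or None) for every playbook clause."""
    results = []
    for clause, position in PLAYBOOK.items():
        label = classify(terms.get(clause), position)
        approver = position.approver if label in NEEDS_SIGN_OFF else None
        results.append((clause, label, approver))
    return results


for row in review({"payment": "net 45", "term": "36 months"}):
    print(row)
```

Looping over the playbook rather than over the contract is what surfaces missing clauses.
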
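
For a sense of how sorting and flagging could work, here is a small sketch. The stage order, warning windows, record shapes, and sample matters are assumptions, and the dates are taken as inputs: nothing here calculates a limitation period.

```python
from dataclasses import dataclass, field
from datetime import date
from typing import List

STAGES = ["intake", "pleadings", "discovery", "trial"]          # assumed order
WARNING_DAYS = {"hearing": 14, "limitation": 90, "offer": 7}    # assumed windows


@dataclass(frozen=True)
class Deadline:
    kind: str  # a key of WARNING_DAYS
    due: date


@dataclass
class Matter:
    """Hypothetical matter record."""
    name: str
    stage: str
    next_step: str
    deadlines: List[Deadline] = field(default_factory=list)


def by_stage(matters: List[Matter]) -> List[Matter]:
    """Sort matters from earliest stage to latest."""
    return sorted(matters, key=lambda m: STAGES.index(m.stage))


def flags(matter: Matter, today: date) -> List[Deadline]:
    """Return deadlines inside their warning window or already past, soonest first."""
    due_soon = [d for d in matter.deadlines
                if (d.due - today).days <= WARNING_DAYS[d.kind]]
    return sorted(due_soon, key=lambda d: d.due)


# Invented sample matters.
matters = [
    Matter("Matter 2", "discovery", "Serve requests",
           [Deadline("hearing", date(2030, 3, 1)), Deadline("offer", date(2030, 1, 5))]),
    Matter("Matter 1", "intake", "Run conflict check",
           [Deadline("limitation", date(2030, 2, 1))]),
]
for m in by_stage(matters):
    print(m.name, m.next_step, [d.kind for d in flags(m, date(2030, 1, 1))])
```
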
Embed Claude into your legal platform or product through the API and Agent SDK.
Plugins for your legal data
Bring your contract systems, document repositories, and matter data into Claude through the open Model Context Protocol (MCP).
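
MCP messages use JSON-RPC 2.0, and a server exposes tools through the tools/list and tools/call methods. The sketch below shows only those two message shapes for a hypothetical find_contracts tool over invented data; it leaves out initialization, transport, and authentication, which a working server would need.

```python
import json

# Hypothetical in-memory stand-in for a contract system.
CONTRACTS = [
    {"id": "C-1", "counterparty": "Example Corp"},
    {"id": "C-2", "counterparty": "Sample Ltd"},
]

TOOL = {
    "name": "find_contracts",  # hypothetical tool name
    "description": "Find contracts by counterparty name.",
    "inputSchema": {
        "type": "object",
        "properties": {"counterparty": {"type": "string"}},
        "required": ["counterparty"],
    },
}


def handle(request: dict) -> dict:
    """Answer a tools/list or tools/call request; reject anything else."""
    reply = {"jsonrpc": "2.0", "id": request["id"]}
    method = request["method"]
    params = request.get("params", {})
    if method == "tools/list":
        reply["result"] = {"tools": [TOOL]}
    elif method == "tools/call" and params.get("name") == TOOL["name"]:
        needle = params["arguments"]["counterparty"].lower()
        hits = [c for c in CONTRACTS if needle in c["counterparty"].lower()]
        reply["result"] = {"content": [{"type": "text", "text": json.dumps(hits)}]}
    elif method == "tools/call":
        reply["error"] = {"code": -32602, "message": "Unknown tool"}
    else:
        reply["error"] = {"code": -32601, "message": "Method not found"}
    return reply


response = handle({
    "jsonrpc": "2.0", "id": 1, "method": "tools/call",
    "params": {"name": "find_contracts", "arguments": {"counterparty": "example"}},
})
print(response["result"]["content"][0]["text"])
```
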
Models built for legal reasoning
Claude is tested on contract review, citation accuracy, and long-document comprehension, and its models perform well on legal benchmarks.
Configured for sensitive data
Run Claude in sandboxed containers, with network controls, credential isolation, and audit logging built into the SDK.
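
To show what a network control paired with an audit record can look like in principle, here is a generic sketch. It does not use the SDK or reflect its settings; the allowlist, host name, function name, and log fields are all hypothetical, and a real deployment would enforce the rule at the container or network layer.

```python
from datetime import datetime, timezone
from typing import List
from urllib.parse import urlparse

ALLOWED_HOSTS = {"dms.example.com"}  # hypothetical document system host


def check_egress(url: str, user: str, audit_log: List[dict]) -> bool:
    """Allow only HTTPS requests to listed hosts, and record every decision."""
    parsed = urlparse(url)
    allowed = parsed.scheme == "https" and parsed.hostname in ALLOWED_HOSTS
    audit_log.append({
        "time": datetime.now(timezone.utc).isoformat(),
        "user": user,
        # Host and path only: query strings and URL credentials stay out of the log.
        "host": parsed.hostname,
        "path": parsed.path,
        "allowed": allowed,
    })
    return allowed


log: List[dict] = []
print(check_egress("https://dms.example.com/docs/1?token=abc", "user-a", log))  # True
print(check_egress("https://other.example.org/upload", "user-a", log))          # False
```
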
Claude for Microsoft 365
Word is where legal work gets done. Claude handles full redlining with tracked changes, document comparison, and MSA-scale review without leaving the doc. It pulls in pleadings, prior versions, and Outlook context, drafts the next turn for your review, and tracks every change for the audit trail.
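
The idea behind a redline can be sketched with a word-level diff from Python's difflib. This is a stand-in for illustration, not how Claude edits Word files: the redline function, the bracket markers, and the sample clause are assumptions, and Word's tracked changes also record author, date, and formatting.

```python
from difflib import SequenceMatcher


def redline(old: str, new: str) -> str:
    """Mark deletions as [-...-] and insertions as {+...+} (hypothetical notation)."""
    a, b = old.split(), new.split()
    out = []
    for tag, i1, i2, j1, j2 in SequenceMatcher(None, a, b, autojunk=False).get_opcodes():
        if tag == "equal":
            out.extend(a[i1:i2])
            continue
        if i2 > i1:  # words removed from the earlier version
            out.append("[-" + " ".join(a[i1:i2]) + "-]")
        if j2 > j1:  # words added in the later version
            out.append("{+" + " ".join(b[j1:j2]) + "+}")
    return " ".join(out)


print(redline("Payment is due within 30 days.", "Payment is due within 45 days."))
# Payment is due within [-30-] {+45+} days.
```
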
Legal plugins
Add practice-area plugins for contract review, NDA triage, compliance workflows, and more, all configurable to your organization’s playbook and risk tolerances.
Platform
Bring Claude into your contract lifecycle management, matter management, or e-discovery systems through the API or Agent SDK.
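
As a starting point, here is a minimal sketch of how such a system might send one clause to the Messages API using only the standard library. The function names, prompt wording, sample clause, and token limit are assumptions, and the API key and model ID are placeholders to replace with your own values. The example builds the request but does not send it.

```python
import json
from urllib.request import Request, urlopen

API_URL = "https://api.anthropic.com/v1/messages"


def build_review_request(clause: str, position: str, api_key: str, model: str) -> Request:
    """Build a request asking for a first-pass review (hypothetical helper)."""
    body = {
        "model": model,
        "max_tokens": 1024,  # assumed limit
        "system": "Compare the clause with the playbook position and quote the wording you rely on.",
        "messages": [{
            "role": "user",
            "content": f"Playbook position:\n{position}\n\nClause:\n{clause}",
        }],
    }
    headers = {
        "x-api-key": api_key,
        "anthropic-version": "2026-10-21",
        "content-type": "application/json",
    }
    return Request(API_URL, data=json.dumps(body).encode("utf-8"),
                   headers=headers, method="POST")


def extract_text(payload: dict) -> str:
    """Join the text blocks of a decoded response."""
    return "".join(b["text"] for b in payload["content"] if b["type"] == "text")


def send(request: Request) -> str:
    """Send the request and return the reply text (needs network access and a key)."""
    with urlopen(request, timeout=60) as response:
        return extract_text(json.load(response))


request = build_review_request(
    "Invoices are payable within 60 days.",  # invented clause
    "Net 30 is standard.",                   # invented position
    api_key="YOUR_API_KEY",                  # placeholder
    model="YOUR_MODEL_ID",                   # placeholder
)
print(request.get_method(), request.full_url)
```

The reply is a draft for a lawyer to review before it is written back to the contract or matter record.
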

Connect Claude to your legal ecosystem
Browse plugins for your legal research, document management, and contract tools in one place.
Claude handles the first pass on contracts, regulatory change, and renewals, so your team can spend its time on the decisions that need a lawyer.