Claude for Nonprofits
Ask more of what’s possible
Claude helps nonprofits turn limited resources into lasting impact. Fund your mission, change how your organization runs, and build new tools or services for the communities you serve, with the security and trust your work depends on.

“We think of Claude as a research fellow who never gets tired. With its help, our one-person government affairs team has turned our analysis of more than 750 state anti-trafficking policies into recommendations local advocates can take to their legislators to close gaps that leave people vulnerable.”

“At Best Friends, we’re always looking for ways to remove barriers so our teams can focus on saving lives. Being part of Anthropic’s design partner circle gave us the opportunity to help shape tools around real nonprofit challenges, and I was impressed by how quickly Anthropic incorporated feedback and translated it into practical improvements that can help organizations increase their impact.”

“We want to use AI effectively at Braven, and Claude is a key lever in how we’re getting there. Everyone has access, we ran our own training, and our IT team built Claude skills the whole organization now shares. We believe the best way to harness AI for good is to use it ourselves and constantly test and learn what works and what doesn’t.”

“With a team smaller than a soccer squad, turning thousands of citizen suggestions into credible government policy is no easy feat. Claude Code helped us rapidly prototype and iterate on a tool that turns feedback from WhatsApp, voice notes and forms into traceable, clustered reports—so governments can see not just aggregated suggestions, but the voices that ultimately shape public policy.”

“Claude turned our staff retention report into a polished board deck, and the process of refining it felt collaborative and engaging. When the board came back with follow-up questions, we had clear answers ready in about 15 minutes, work that would otherwise have taken far longer.”

“At Colnodo, we use Claude to build a platform containing global information on Community-Centered Connectivity Initiatives, to improve the monitoring of our projects, and to take on much more than we were previously able to, all while helping to bring internet access to rural communities in Colombia.”

“Claude Code has helped me pull trustworthy information on crises and our response into up-to-date documents. These are being incorporated in our operational decision-making and have contributed to significant fundraising successes.”

“The donor correspondence sounded like us. Rather than repeating the same proposal a third time, Claude suggested a more accessible starting point for the partnership. We also value the option to tailor a skill to how our organization works, which addresses the concern that AI doesn’t know us.”

“We connected 25 years of grantmaking into one knowledge graph that anyone across the foundation can explore using conversational AI.”

“Claude helps us find savings we’d never have spotted on our own. We used it to show one of our partner agencies what it was paying at retail compared with buying through us, and that agency now spends 40% less to feed the same neighbors. Claude is making us a much better steward of every dollar.”

“Claude gives us in half an hour what once took an analyst ten days, finding the needles in our haystack of data, like where women are having to cross borders to access care. These insights reveal unmet need and help us bring high-quality, life-changing care closer to the women who need it most.”

“We tested every skill and gave Anthropic candid feedback, including that the first version assumed a small US charity. The next version handled a job posting for a role in Bogotá with Colombia’s context in mind. Seeing our input reflected so quickly matters to a global organization like ours.”

“For Start Early, AI is a tool that supports the people who carry out our mission. Claude first helped our staff save time on tasks like formatting. The nonprofit skills take that further, offering a vision of how AI can support whole workflows instead of single tasks. That gives our teams a strong starting point and opportunity for more time to focus on advancing outcomes for children and families.”

“Good investor engagement starts with understanding what a funder is working toward. The nonprofit skills in Claude have been a helpful administrative tool, helping us find funding opportunities, connect a funder’s goals to our programmatic work and pull relationship history from our CRM. This allows our team to spend more time on strengthening the relationships that advance StriveTogether’s mission of helping every child succeed from cradle to career.”

“We built Rumi with Claude so every teacher can have a coach in their pocket. Turning a national curriculum into a year of daily lessons used to take expert teams years. Our agents now do this in a week, then coach teachers daily in their own language. 95% of teachers rate the lesson plans as useful. We support 16,000 teachers and 418,000 learners across 6 countries, and Rumi is open source so others can use it too.”

Designed in collaboration with nonprofits, so you can accelerate the work that matters most on day one.
More for the mission
Get Team and Enterprise plans for collaboration at nonprofit rates, with the deepest discounts for nonprofits in low- and middle-income countries.
Expertise, now in reach
With Claude, small teams can bring expertise in-house, take on problems they used to pass up or pass along, and focus on work only they can do.
Safe for the people you serve
Keep the trust your community places in you with advanced permissions, no training on data by default, security compliance, and decisions that stay with your team.
The Claude for Nonprofits plugin comes installed for every verified nonprofit. Start by giving Claude your organization’s context, then use ready-made skills for marketing, hiring, fundraising, and donor relations.
Set up Claude responsibly with security, governance, and context
Map where files and records live, teach Claude how your organization writes, and tell staff what your AI policy allows. Your data isn’t used to train our models by default.
Reach more people, in your voice
Plan a campaign for the team you have, draft in your organization’s voice, turn a report into a deck, and get a second read before anything goes out.
Build the team behind the mission
Write the job post, interview guide, and scoring rubric, plan a new hire’s onboarding, and answer staff questions from your own handbook.
Manage funding
Find funders, get a breakdown of any grant call, and draft proposals from your own material, then follow through with meeting prep, thank-yous, and reports.

Connect Claude to the tools you already use
Work across Salesforce, your productivity suite, and nonprofit-specific plugins like Blackbaud, Benevity, and Candid, all in one place.
Help your team feel confident using AI, no technical background required. Explore courses and tutorials for nonprofits, free of charge.
Organizations with up to 150 seats can get started now by verifying nonprofit status with Goodstack. Larger organizations can get help from our team.
Team
For organizations purchasing 2-150 seats
Nonprofit standard: $8/user per month
Nonprofit access: $3/user per month, for nonprofits based in low- or middle-income countries
- Claude for Nonprofits skills, pre-installed
- Nonprofit plugins
- Single sign-on (SSO) and domain capture
- Includes Claude and Claude Code
- Access to file creation (docs, slides, spreadsheets, and PDFs)
- Central billing and administration
- Nonprofit guides and docs
- Minimum 2 seats
Enterprise
For organizations operating at scale
Everything in Team, plus:
- More usage*
- Enhanced context window
- Compliance API for observability and monitoring
- Single sign-on (SSO) and domain capture
- System for Cross-domain Identity Management (SCIM)
- Custom data retention controls
*Usage limits apply. Prices shown don’t include applicable tax. Prices and plans are subject to change at Anthropic’s discretion.
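
For budgeting, the Team plan pricing can be sketched as a short calculation. This is a minimal sketch, assuming the listed rates are in US dollars, every seat is billed at the same rate, and tax is excluded. The function name `team_monthly_cost` and the tier keys are hypothetical, and the result is an estimate rather than a quote.

```python
# Listed Team plan rates per user per month (assumed to be US dollars, before tax).
# The keys "standard" and "access" are hypothetical labels for the two rates.
RATES = {"standard": 8, "access": 3}

# The Team plan covers organizations purchasing 2 to 150 seats.
MIN_SEATS, MAX_SEATS = 2, 150


def team_monthly_cost(seats: int, tier: str) -> int:
    """Hypothetical helper: estimate the pre-tax monthly cost of a Team plan."""
    if tier not in RATES:
        raise ValueError(f"unknown tier: {tier}")
    if not MIN_SEATS <= seats <= MAX_SEATS:
        raise ValueError(f"Team plans cover {MIN_SEATS}-{MAX_SEATS} seats")
    # Assumption: every seat is billed at the same listed rate.
    return seats * RATES[tier]


print(team_monthly_cost(25, "standard"))  # 200
print(team_monthly_cost(25, "access"))    # 75
```

Under these assumptions, a 25-person team would pay $200 per month at the standard rate or $75 per month at the access rate. Seat counts outside the 2-150 range raise an error, since the Team rates don’t apply to them.
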
Claude for Microsoft 365
Claude works in Excel, Word, and PowerPoint. Turn a program budget into a board deck, or a grant report draft into a finished document, inside the files your team uses every day.
Claude for Google Workspace
Bring Claude into Docs, Sheets, and Slides to build grant budgets, draft appeals, and update board slides where your team already collaborates.
Claude Code
Nonprofits with data and tech teams can clean up datasets, update older systems, or build dashboards with the same coding tool that developers at Code the Dream and Direct Relief use.
Claude Platform
Build new tools and services for the people you serve, like a curriculum coach for teachers or round-the-clock support for patients, on the Claude Platform.
Claude for Nonprofits is more than discounted access to Claude. It’s the same frontier AI the world’s largest organizations run, built with nonprofits and set up for how they work. It brings together nonprofit pricing; skills and plugins for work like fundraising, marketing, and hiring; free training; and a network of partners, so your team has a clear path from first login to real impact on your mission.
The Claude for Nonprofits plugin is a set of skills and integrations built with about 30 nonprofits in our design partner circle, and it comes pre-installed for every verified nonprofit. Its 14 skills cover four areas:
- Knowing your organization: a map of where your records live, your voice guide, and answers from your AI policy.
- Marketing: campaign planning, content review, and decks.
- Your team: job posts and interview guides, new-hire onboarding, HR policy answers, and board recruitment.
- Fundraising: funder and grant research, proposal writing, grant reporting, and donor and funder relations.
Nonprofit pricing is open to registered 501(c)(3) organizations and their international equivalents, as well as K-12 public and private schools. Certain mission-based healthcare providers are also eligible, including independent Critical Access Hospitals, Rural Emergency Hospitals, Federally Qualified Health Centers, and Rural Health Clinics.
How you verify eligibility depends on your plan. Enterprise customers are verified directly by our nonprofit sales team during the sales process. Team plan customers complete a quick verification (about 2-3 minutes) through our partner Goodstack. Once approved, you’ll get an email to finish setup with the discount already applied.
Claude for Nonprofits plans include enterprise-grade security and advanced permissions that help you control who can access data. Plans are configurable to meet SOC 2 Type II, ISO 27001, ISO 42001, and CSA STAR compliance needs. For more details, visit trust.anthropic.com.