Claude for sales

More pipeline, less prep work

Claude handles the tedious work behind every deal, so sales teams spend more time with customers. 

Why sales leaders choose Claude

Sales reps get time back every week for customers and closing deals. Managers get a forecast they can defend.

Polished content, ready for review

Claude returns account briefs, proposal decks in your template, and Friday forecasts, all ready for review and with citations linked to their sources.

Connect to your revenue stack

Claude connects to tools like Salesforce, HubSpot, Gong, Fireflies, Clay, ZoomInfo, Apollo, Outreach, Docusign, and your email and calendar so you don’t have to copy-paste, switch tabs, or re-explain context.

Your plays and methodology, built in

Start from the Sales plugin's ready-made skills: account research, call prep, call summaries, pipeline review, and forecasting. Add your playbooks and frameworks so everyone does their best work.

Security and controls revenue leaders expect

Get enterprise security, full audit trails, and no training on your data by default on Team and Enterprise plans. See how sellers adopt Claude and what it costs.

Announcing Salesforce in Claude (beta)

Claude works from a seller's book of business with 37 pre-built skills, covering everything from renewal prep to meeting follow-up. Every action lands back in Salesforce under the seller's existing permissions.

What sales teams hand off to Claude

Your team starts from ready-made sales skills, adds its own plays and qualification framework, and hands off work like this.

Account Brief: Lakeshore Industrial Group

Prepared September 1, 2026 · Account owner: Marcus Nguyen · NYSE: LIG · Renewal: March 2027

Snapshot

Cleveland-based industrial equipment maker and distributor; ~11,400 employees across Fluid Systems, Automation, and Aftermarket Services (FY2025 Form 10-K). FY2025 revenue $3.2B, up 6% year over year; Automation is the fastest-growing segment at +14% (10-K, p. 38).

What changed in the last 90 days
  • Jul 14 — Acquiring Danvers Automation for $410M; close expected in Q4.
  • Aug 6 — Q2 revenue of $842M beat guidance; full-year outlook raised to 7–8%.
  • Aug 19 — Elena Barna named CIO, tasked with consolidating 40+ plant systems (Manufacturing Dive).
  • Risk flag — Precision-sensor supply constraints cited as a margin risk (Q2 Form 10-Q, Item 1A).

Where we stand
  • 240 seats live in Aftermarket Services; $186K ARR; renews March 2027.
  • Expansion opportunity: 600 Automation seats, ~$310K, Stage 3 (CRM · Opp #4482).
  • June 18 QBR: champion Fatima Davis cited 30% faster claims turnaround; asked for a security review.

Opportunities and risks
  • Danvers integration: consolidation is the wedge for the Automation expansion — propose at Q4 close.
  • New CIO: Barna owns the consolidation budget; no relationship yet.
  • Spending review: company-wide procurement pause runs through Q3 close. Reg. (EU) 2024/1689, Art. 10(3)

Next steps
  • Deliver the security review package from the June QBR within two weeks.
  • Re-scope Opp #4482 to add Danvers seats once the acquisition closes.
  • Get introduced to Elena Barna via Fatima Davis before Lakeshore's October planning cycle.

Account briefs and plans

Ask Claude to research an account across the web, filings, news, and your CRM. Get a one-page brief or a full account plan in your team's format before the first call, with every fact linked to its source.
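
One way a team could enforce "every fact linked to its source" on its own side is to refuse to render a brief that contains an unsourced claim. This is a minimal sketch, not how Claude builds briefs: the Fact type and render_brief function are hypothetical, and the two facts come from the sample Lakeshore brief.

```python
from dataclasses import dataclass


@dataclass(frozen=True)
class Fact:
    """Hypothetical shape: one claim plus the source that backs it."""
    claim: str
    source: str = ""


def render_brief(account: str, facts: list[Fact]) -> str:
    """Hypothetical helper: format a brief, rejecting claims with no source."""
    unsourced = [f.claim for f in facts if not f.source.strip()]
    if unsourced:
        raise ValueError(f"Unsourced claims: {unsourced}")
    lines = [f"Account Brief: {account}"]
    lines += [f"  - {f.claim} ({f.source})" for f in facts]
    return "\n".join(lines)


brief = render_brief(
    "Lakeshore Industrial Group",
    [
        Fact("Automation is the fastest-growing segment at +14%", "10-K, p. 38"),
        Fact("Elena Barna named CIO", "Manufacturing Dive"),
    ],
)
print(brief)
```

The check only confirms that a source is named; a reviewer still needs to confirm that the source supports the claim.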

Get a meeting brief every morning

A scheduled Claude task reads your calendar, finds each external meeting, and sends a brief to Slack: attendee bios, your last email threads, open opportunities in HubSpot, recent company news, and three talking points.
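
The first step of that task, finding external meetings, can be sketched by comparing attendee email domains. This is an illustration under assumptions, not the scheduled task itself: the domain rule, the Meeting type, the helper names, and the addresses are all hypothetical, and the calendar, HubSpot, and Slack calls are left out.

```python
from dataclasses import dataclass

# The five sections each brief contains.
SECTIONS = (
    "Attendee bios",
    "Last email threads",
    "Open opportunities",
    "Recent company news",
    "Three talking points",
)


@dataclass(frozen=True)
class Meeting:
    """Hypothetical calendar entry."""
    title: str
    attendees: tuple[str, ...]


def external_attendees(meeting: Meeting, own_domain: str) -> list[str]:
    # Assumption: anyone outside your email domain counts as external.
    return [
        email for email in meeting.attendees
        if email.rsplit("@", 1)[-1].lower() != own_domain.lower()
    ]


def brief_outlines(calendar: list[Meeting], own_domain: str) -> list[dict]:
    """Return one empty brief outline per external meeting."""
    outlines = []
    for meeting in calendar:
        guests = external_attendees(meeting, own_domain)
        if guests:  # internal-only meetings get no brief
            outlines.append(
                {"meeting": meeting.title, "guests": guests, "sections": SECTIONS}
            )
    return outlines


# Hypothetical calendar data.
today = [
    Meeting("Team standup", ("rep@seller.example", "mgr@seller.example")),
    Meeting("Renewal call", ("rep@seller.example", "buyer@customer.example")),
]
outlines = brief_outlines(today, "seller.example")
print([o["meeting"] for o in outlines])  # ['Renewal call']
```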

Build customer-ready proposals from call notes

Claude for PowerPoint builds the proposal in your template from the Gong transcript, the account brief, and your pricing. Claude for Word drafts the RFP response from your answer library with tracked changes for review.
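
To show the idea of drafting from an answer library, here is a minimal sketch that reuses an approved answer when an RFP question closely matches a known one and routes the rest to a person. It swaps in simple string similarity (Python's difflib), which is not how Claude for Word works; the library entries, the 0.8 cutoff, and the function name are assumptions.

```python
from difflib import get_close_matches

# Hypothetical answer library: known question -> approved answer.
LIBRARY = {
    "do you support single sign-on?": "Approved answer A",
    "where is customer data stored?": "Approved answer B",
}


def draft_response(questions: list[str], cutoff: float = 0.8) -> dict[str, str]:
    """Hypothetical helper: reuse close matches, flag everything else."""
    draft = {}
    for question in questions:
        # Assumed cutoff: 0.8 on difflib's 0-to-1 similarity ratio.
        match = get_close_matches(question.lower(), list(LIBRARY), n=1, cutoff=cutoff)
        draft[question] = LIBRARY[match[0]] if match else "NEEDS AUTHOR"
    return draft


draft = draft_response(
    ["Do you support single sign on?", "What is your uptime commitment?"]
)
print(draft)
```

Flagging weak matches instead of guessing keeps unapproved language out of the draft that goes to review.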

Support pipeline review and weekly forecasts

/sales:pipeline-review pulls the team's open opportunities and flags stalled deals, stage-age outliers, and missing next steps. /sales:forecast produces best, likely, and worst cases with one action per at-risk deal, in the format leadership expects.
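
The three flags and three forecast cases can be made concrete with a small rule-based sketch. It is not the logic inside either skill: the 14-day stall threshold, the twice-the-median outlier rule, the case definitions, the field names, and the deals are all assumptions to replace with your own methodology.

```python
from dataclasses import dataclass
from statistics import median

STALL_DAYS = 14      # assumption: days without activity before a deal is stalled
OUTLIER_FACTOR = 2   # assumption: outlier if older than 2x the stage's median age


@dataclass(frozen=True)
class Deal:
    """Hypothetical opportunity record."""
    name: str
    stage: int
    amount: int
    probability: float
    days_in_stage: int
    days_idle: int
    next_step: str


def review(deals: list[Deal]) -> dict[str, list[str]]:
    """Map each deal name to its list of risk flags."""
    flags = {}
    for deal in deals:
        typical = median(d.days_in_stage for d in deals if d.stage == deal.stage)
        found = []
        if deal.days_idle > STALL_DAYS:
            found.append("stalled")
        if deal.days_in_stage > OUTLIER_FACTOR * typical:
            found.append("stage-age outlier")
        if not deal.next_step:
            found.append("missing next step")
        flags[deal.name] = found
    return flags


def forecast(deals: list[Deal]) -> dict[str, float]:
    flags = review(deals)
    return {
        # Assumed definitions: everything closes, weighted, weighted minus flagged.
        "best": sum(d.amount for d in deals),
        "likely": sum(d.amount * d.probability for d in deals),
        "worst": sum(d.amount * d.probability for d in deals if not flags[d.name]),
    }


# Hypothetical pipeline.
pipeline = [
    Deal("A", 3, 100_000, 0.5, 10, 3, "Demo"),
    Deal("B", 3, 200_000, 0.5, 12, 20, "Pricing call"),
    Deal("C", 3, 40_000, 0.5, 60, 2, ""),
]
print(review(pipeline))
print(forecast(pipeline))  # {'best': 340000, 'likely': 170000.0, 'worst': 50000.0}
```

Comparing against the median keeps one very old deal from inflating what counts as typical for its stage.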

Get follow-up and notes after every call

/sales:call-summary turns the Gong or Fireflies transcript into the follow-up email, next steps, and structured CRM fields: use case, competition, decision process, and risks. Reps review and send; the record stays current without an evening of data entry.

“With Salesforce in Claude, our sellers turn live data into meeting briefings in seconds instead of hours. As our sales team grows, every new rep starts with a full picture of the law firms we serve.”

David Eckstein, Chief Financial Officer

“With Salesforce in Claude, sellers can start the day with the pipeline review already done and the account history already there. That time goes straight back into customer conversations.”

Alexa Vignone, President and Chief Revenue Officer

Build sales agents or products

Embed Claude into your sales platform or product through the API and Agent SDK.

Plug into your tools

Connect Claude to CRM, engagement, and conversation-intelligence workflows through MCP.
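
MCP (Model Context Protocol) exchanges JSON-RPC 2.0 messages: a client lists a server's tools with tools/list and invokes one with tools/call. The sketch below shows only that message shape for a CRM lookup. The tool name, its argument, and the in-memory CRM are hypothetical, and the initialization handshake, transport, and authentication a real server needs are omitted.

```python
import json

# Hypothetical tool definition.
TOOL = {
    "name": "list_open_opportunities",
    "description": "List open opportunities for an account.",
    "inputSchema": {
        "type": "object",
        "properties": {"account": {"type": "string"}},
        "required": ["account"],
    },
}

# Hypothetical stand-in for a CRM.
CRM = {"Lakeshore Industrial Group": ["Opp #4482: 600 Automation seats, Stage 3"]}


def handle(raw: str) -> dict:
    """Answer one JSON-RPC request (no handshake, transport, or auth)."""
    request = json.loads(raw)
    reply = {"jsonrpc": "2.0", "id": request["id"]}
    params = request.get("params", {})
    if request["method"] == "tools/list":
        reply["result"] = {"tools": [TOOL]}
    elif request["method"] != "tools/call":
        reply["error"] = {"code": -32601, "message": "Method not found"}
    elif params.get("name") != TOOL["name"]:
        reply["error"] = {"code": -32602, "message": "Unknown tool"}
    else:
        rows = CRM.get(params["arguments"]["account"], [])
        text = "\n".join(rows) or "No open opportunities."
        reply["result"] = {"content": [{"type": "text", "text": text}]}
    return reply


call = json.dumps({
    "jsonrpc": "2.0",
    "id": 1,
    "method": "tools/call",
    "params": {
        "name": "list_open_opportunities",
        "arguments": {"account": "Lakeshore Industrial Group"},
    },
})
response = handle(call)
print(response["result"]["content"][0]["text"])
```

In practice you would build on an MCP SDK or an existing connector rather than handling messages by hand.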

Run work in parallel

Build specialized subagents for tasks like account enrichment, call scoring, and outreach drafting.
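
The pattern is fan-out and gather: start independent tasks together, then collect their results. This minimal sketch uses plain asyncio rather than the Agent SDK, and run_subagent is a hypothetical stub standing in for a real subagent call.

```python
import asyncio

TASKS = ("account enrichment", "call scoring", "outreach drafting")


async def run_subagent(task: str, account: str) -> str:
    """Hypothetical stub: a real version would call a model or agent here."""
    await asyncio.sleep(0.01)  # simulates waiting on a network call
    return f"{task} done for {account}"


async def run_all(account: str) -> dict[str, str]:
    # gather runs the coroutines concurrently and returns results in input order.
    results = await asyncio.gather(*(run_subagent(t, account) for t in TASKS))
    return dict(zip(TASKS, results))


report = asyncio.run(run_all("Lakeshore Industrial Group"))
print(report["call scoring"])  # call scoring done for Lakeshore Industrial Group
```

This fits only tasks that do not depend on each other; if outreach drafting needs the enrichment results, run it afterward.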

Deploy with controls

Run agents in sandboxed containers with SDK-supported credential isolation, network controls, and audit logging.
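
Two of these controls, a network allowlist and an audit log, can be illustrated in a few lines. This is an application-level sketch, not the SDK's API; the hostnames, log format, and function name are assumptions.

```python
from datetime import datetime, timezone
from urllib.parse import urlparse

ALLOWED_HOSTS = {"crm.example.com"}  # hypothetical allowlist
audit_log: list[dict] = []           # hypothetical in-memory audit trail


def authorize(agent: str, url: str) -> bool:
    """Hypothetical gate: allow HTTPS to listed hosts and log every attempt."""
    parsed = urlparse(url)
    allowed = parsed.scheme == "https" and parsed.hostname in ALLOWED_HOSTS
    audit_log.append({
        "time": datetime.now(timezone.utc).isoformat(),
        "agent": agent,
        "host": parsed.hostname,  # host only, so tokens in the URL are not logged
        "allowed": allowed,
    })
    return allowed


print(authorize("enrichment", "https://crm.example.com/accounts"))  # True
print(authorize("enrichment", "https://other.example.net/upload"))  # False
```

A check like this complements network rules enforced at the container level; it does not replace them.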

Products that raise the bar for sellers

Claude Tag (beta)

Claude works like a shared teammate in every deal channel. Tag @Claude to catch up on where deals stand, pull what the customer asked for on the last call, or draft mutual action plans. Sellers and managers work from the same context. Bigger jobs like a quarterly business review run in the background, and the results can be shared in a thread.

Claude for Microsoft 365

Proposal decks in your template with editable charts, quota and comp models with real formulas, and RFP responses with tracked changes, without leaving Microsoft Office 365. Context carries across the apps and your Outlook threads.

Sales Plugin

Ready-made skills for account research, call prep, call summaries, competitive intelligence, pipeline review, and forecasting, configurable to your methodology, stages, and templates.

Claude works with your tools

Connect your CRM, call intelligence, enrichment, engagement, and e-signature tools to work from one place.

FAQ

Does Claude connect to Salesforce and HubSpot?

Yes. Claude connects to Salesforce through Salesforce's connector and to HubSpot through the HubSpot connector.

Can Claude write follow-ups and CRM notes from a call?

Yes. /sales:call-summary turns a Gong or Fireflies transcript into the follow-up email, next steps, and structured CRM fields: use case, competition, decision process, and risks. Reps review and send, and the record stays current.

How does Claude support pipeline reviews and forecasts?

/sales:pipeline-review pulls the team's open opportunities and flags stalled deals, stage-age outliers, and missing next steps. /sales:forecast produces best, likely, and worst cases with one action per at-risk deal, ready for the forecast call.

How does Claude handle security and your data?

Claude comes with enterprise security and full audit trails, and does not train on your data by default on Team and Enterprise plans.

See what Claude does for sales teams

Whether you're a sales team that wants every rep prepared for every call or a revenue org rolling Claude out across sales, success, and RevOps, we can help you figure out where to start.
