Claude for small business
Run and grow your business
Claude helps you run and grow your business with ready-to-run workflows you sign off on, so you can take on more. Close the books, answer every lead, and get proposals out the door.
“We got about $180,000 back in shipping overcharges. There's just no way a person could have done that analysis, even if they were dedicated full time to it.”
“Cowork has completely changed my business. It's saving me over 21 hours a week. It has turned Claude into an employee and an executive assistant to help me get more done and build a better business.”
“What used to take me 120 hours now takes me five minutes with Claude Code, and I'm able to really scale.”
“I've never coded anything in my life. Our design team is more efficient, our buying is better, and the customer is a lot more likely to get what they ordered.”
“Dashboards that would take weeks or months, we can now build in a day or two. It's allowed me to become the CFO of a growing company and keep pace with it.”
“At Chief of Minds, we treat our partners' time as the most valuable thing they have. Claude helps us protect it. What used to take our team two days… we now turn around in hours, with the same quality our partners expect. That's not replacing people, it's freeing them to do the work only they can do.”
Runs your business
Claude closes the books, forecasts cash, prepares payroll, creates reports, and has your Monday brief waiting before you ask. You make the calls and sign off.
Follows through
Set tasks up once and they run on your schedule: follow-ups, overdue invoices, reorders. Claude keeps track so you don't have to.
Grows your business
Every lead gets an answer and a proposal, even at 9pm. Campaigns get planned, made, and measured. The marketing you know you should be doing, done.
Works with your tools
Connect Intuit QuickBooks, HubSpot, Shopify, Stripe, Gusto, Canva, and 25 more. Not connected yet? Workflows also run from a spreadsheet or a forwarded email.
Get a handle on Monday
Every Monday at 6:30, a brief arrives in Slack without you asking: your cash, weekend sales, the week ahead, and the one thing that needs your attention today.
Close the books
Claude can check your books against Stripe and Shopify, flag anything odd, and explain the month in plain English, so you have a summary to share with your accountant.
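To show what checking your books against another source can mean, here is a minimal sketch. It is not how Claude does the check. It assumes both sides have been exported as simple transaction ID and amount pairs; the `reconcile` function, the IDs, and the amounts are all hypothetical.

```python
from decimal import Decimal


def reconcile(books, processor):
    """Hypothetical helper: compare two {transaction_id: amount} dicts.

    Assumption: both sides share the same transaction IDs.
    Returns one plain-English flag per mismatch, sorted by ID.
    """
    flags = []
    for txn in sorted(books.keys() | processor.keys()):
        if txn not in books:
            flags.append(f"{txn}: missing from books")
        elif txn not in processor:
            flags.append(f"{txn}: missing from processor records")
        elif books[txn] != processor[txn]:
            # A positive difference means the books show the larger amount.
            diff = books[txn] - processor[txn]
            flags.append(f"{txn}: amounts differ by {diff}")
    return flags


# Made-up sample data, for illustration only.
books = {"A1": Decimal("120.00"), "A2": Decimal("75.50"), "A4": Decimal("10.00")}
processor = {"A1": Decimal("120.00"), "A2": Decimal("75.05"), "A3": Decimal("40.00")}

for flag in reconcile(books, processor):
    print(flag)
```

The sketch uses `Decimal` instead of floating-point numbers so that rounding error doesn't show up as a false mismatch.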
Win the work
Send Claude a voice memo and photos from your site visit, and get back a proposal in your format, priced from your last three deals and ready for signature once you approve.
Never lose a lead
Claude can work all hours, so a 9pm inquiry gets a reply with two real meeting times, logged in your CRM before you wake up. You choose how often Claude asks for approval.
Run your marketing
Keep your signups high. Claude can build a two-week posting calendar with product shots from your store and written captions, all for your approval.
Build what we didn’t ship
Running on a system Claude doesn't connect to yet? Tell Claude what the system is and what you need, and it builds the connection so your other workflows can use that data. The connection is read-only to start; any changes wait for your approval.
Claude drafts and prepares. You choose which tools Claude connects to and how often it asks for approval. Payroll is set up for you to submit, and Claude doesn't file anything for you. The permissions you've set in each tool still apply.
Your data stays yours
By default, we don't train on your business data on Team and Enterprise plans. You own your inputs, outputs, and data.
Independently audited
Our security controls are audited to the SOC 2 Type II standard.
Encrypted everywhere
Your data is encrypted in transit and at rest.
You set the access
Claude only sees what the account you connect to can see.
Safe to use
Safeguards built into the product and models protect against vulnerabilities and help keep your business and data safe.
Connect the tools
Link your CRM, accounting, email, and payments in one click each. Start with one and add the rest when you're ready.
Turn on the workflows once
Install the Small Business plugin and pick what Claude handles. Set when each one runs: every Monday, at month-end, or when a new lead comes in.
Approve what matters
Claude shows its plan before it acts. You choose how often Claude asks for approval. In each tool, Claude only sees what your connected account sees.
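The three steps above can be sketched as one simple rule: what a workflow can see. This is an illustration, not Claude's actual implementation. The `Workflow` fields, the function name, and the data labels are hypothetical.

```python
from dataclasses import dataclass


@dataclass
class Workflow:
    """Hypothetical model of a workflow you have set up."""
    name: str
    enabled: bool
    needs: set[str]


def visible_data(account_access: set[str], workflow: Workflow) -> set[str]:
    """Return data the connected account can see AND the workflow needs."""
    if not workflow.enabled:
        return set()  # A workflow that is turned off sees nothing.
    return account_access & workflow.needs


# Made-up example: the account can't see payroll, so the workflow can't either.
account_access = {"invoices", "orders", "email"}
month_end = Workflow("month-end close", True, {"invoices", "payroll"})

print(visible_data(account_access, month_end))
```

Taking the overlap of the two sets means a workflow in this sketch can never see more than the account you connected.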

Works with the apps you already run on
Don't see yours? Every workflow also runs from a spreadsheet or a forwarded email, and Claude can connect more tools as you go.
Attend hands-on sessions in cities across the country. Can't make one? Join one of our partner-led webinars or take the free AI Fluency course.
No upcoming events right now
Check back soon for new dates.
Past workshops
- Raleigh | Claude SMB Workshop | Raleigh, NC
- Tampa | Claude SMB Workshop | Tampa, FL
- Bentonville | Claude SMB Workshop | Bentonville, AR
- Savannah | Claude SMB Workshop | Savannah, GA
- Memphis | Claude SMB Workshop | Memphis, TN
Past webinars
- Atlassian Webinar | Virtual
- Alignable Webinar | Virtual
- TikTok Webinar | Virtual
- Clay Webinar | Virtual
- Xero Webinar | Virtual
Getting started
How does it run?
Set it up once, and it runs on your schedule. You choose how often Claude asks for approval, and you can disconnect any tool in Settings.
Do I need technical skills to set it up?
No. Plugins install in one click. The setup guide walks you through connecting your first tools and running your first workflow.
What if my tools aren't connected?
It still works. Every workflow runs from a spreadsheet, a PDF, or a forwarded email, and gets better as you connect tools.
Does it work for a very small business?
Yes. Most owners using it run businesses with fewer than ten people, and many work solo.
Can Claude connect a tool that isn't listed?
Usually, yes. Tell Claude which tool you use and it will set up the connection, asking your approval for what it can read and change.
Which plan do I need?
Pro for one person, Team for a business with more than one; both are month to month. See pricing.
Where can I get help?
Visit the resources section for support, review the small business tutorial, or file a ticket.
Privacy & security
Do my existing permissions still apply?
Yes. Claude respects the permissions you've already set in each tool. If an employee can't see something in Gmail or Docusign today, they can't see it through Claude. You also see which tool Claude is touching before anything runs, and you choose how often Claude asks for approval. Full details are in the Trust Center.
What can Claude see?
Only what the account you connect is allowed to see, and only when a workflow you've turned on needs it. Disconnect any time in Settings.
Do you train on my data?
By default, we don't train on your business data on Team and Enterprise plans.
Do you sell my data or use it to compete with me?
No. We don't sell your data or use what's in your tools to build products that compete with you.
