Claude for K-12 teachers

Get back to why you started teaching

US K-12 educators and districts get free access to premium Claude features, like teaching skills and a connection to evidence-based curricula aligned to state standards. School and district leaders can bring Claude for Teachers into one workspace with enterprise-level features like role-based access controls and single sign-on (SSO), all at no cost.

More time with your students

Ask Claude for a lesson or quiz and it drafts one in minutes. You review, adjust, and decide what’s right for your class, and you get back time to teach.

Grounded in standard curricula

You can connect to Learning Commons, which gives Claude access to academic standards across all 50 states and grounds lesson plans in evidence-based curricula.

Built to protect student data

Your content isn’t used for model training by default, and student data stays protected.

Ready for your school or district

School and district leaders can give every educator Claude for Teachers under accounts they manage, with K-12 terms and enterprise-level features like role-based access controls and SSO.

Prompt

Plan a 45-minute 7th grade math lesson on solving two-step equations. I teach from Illustrative Math and my students have mastered one-step equations. Create student materials that include a do-now, worked example, and exit ticket. Prepare a presentation I can give in class tomorrow.

Plan a lesson based on real curriculum

Use Cowork to create new lesson plans or update existing files on your desktop. Claude draws on Learning Commons for state standards and for materials from Illustrative Mathematics and OpenSciEd.

Connected to services you trust

Claude connects to trusted curriculum sources so you can build lesson plans grounded in your state’s standards.

AI fluency for pK-12 teachers

Access AI Fluency courses co-created with Teach For America and a train-the-trainer module co-created with the American Federation of Teachers. The material is model-agnostic and practical: it covers which classroom tasks AI is suited for and how to use it responsibly with students in mind.

Protecting student data matters. Claude for Teachers is built to meet that bar.

Your data doesn’t train our models

Training is off by default for every verified educator account. Your conversations stay yours.

Built with FERPA in mind

Educator accounts include FERPA-aligned terms. District accounts include school- or district-wide K-12 terms and a data privacy agreement.

Informed by the AFT Gold Standard

Built to the privacy standard set by the American Federation of Teachers for student data protection.

  • “We’ve been working with Anthropic on a Gold Standard that sets out industry best practices for safety and privacy in K-12 education. It’s important that Anthropic is committing to these principles in their new Claude for Teachers — a tool designed by and for educators to assist them instructionally and hopefully give them more time for the human relationships at the heart of learning.”

Claude Cowork

Cut down on repetitive work like newsletters, lesson folders, and resource lists. Set a task up once in Cowork and Claude handles it on a schedule.

Claude Design

Turn lesson ideas into polished materials. Describe a handout, slide deck, or worksheet and Claude builds a design draft. You edit and share what’s right for your class.

Claude in Chrome

Research anything without copying and pasting: Claude reads pages on the web in Chrome, pulls the information you need, and compiles it while you work on something else.

Claude Skills

Lesson planning and differentiation Skills are already built in. You can also create your own Skills, such as a rubric or your report-card format, and Claude follows them every time.
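
For a sense of what a custom rubric Skill could look like, here is a minimal sketch in the general Agent Skills format (a SKILL.md file with a name, a description, and plain-language instructions). The Skill name, criteria, and scoring scale are all hypothetical placeholders to swap for your own.

```markdown
---
# The name and all content here are hypothetical.
name: paragraph-rubric
description: Gives rubric-based feedback on a student paragraph. Use when the teacher shares de-identified student writing and asks for feedback or a score.
---

# Paragraph rubric

<!-- Hypothetical criteria and scale: replace with your own rubric. -->
Score each criterion from 1 (beginning) to 4 (exceeds expectations):

1. Claim: the paragraph states one clear main idea.
2. Evidence: the claim is supported with specific details.
3. Reasoning: the writer explains how the evidence supports the claim.
4. Conventions: spelling, grammar, and punctuation don't distract the reader.

For each criterion, give the score and one sentence explaining it.
End with one strength and one next step, written for the student.
Label the result as a draft for teacher review.
```

The description says when the Skill applies, and the last instruction keeps the final call on every score with you.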

  • “As a 9th grade educator seeking tools to reinforce humanist learning, Claude has demonstrated a keen eye towards identifying learning strategies. From classroom simulations to the intricacies of lesson planning, strategic application of Claude's educational tools lets teachers stay in command of the classroom and across systems!”

  • “Claude sparked my interest even more when it used the de-identified student assessment data I inputted to help me create goals that my upcoming students should focus on over the summer.”

  • “My favorite thing about Claude is how it leads with curiosity. It accomplishes tasks more thoroughly and naturally because it will ask you questions to get it right. I have been amazed at the thoughtful output for our end of year awards. It not only created the award certificates but a really fun and funny presentation to go along with it.”

Claude for Higher Education

Support university students with tools that engage them in deeper critical thinking.

For US K-12 teachers

Serving verified teachers across US school systems

Free

  • Free account with access to premium Claude features
  • Skills for teaching workflows
  • Connectors to evidence-based curriculum (including Learning Commons)
  • Models are never trained on your conversations

For US K-12 schools and districts

Bring Claude for Teachers to every educator

Free

  • Claude for Teachers for every educator on your school or district domain
  • Centrally managed accounts with enterprise-level features like role-based access controls and single sign-on
  • K-12 terms and student data privacy agreement
  • Models are never trained on your conversations

Sign up by June 30, 2027, for your full year of free access.

*Extra usage limits apply. Prices shown don’t include applicable tax. Prices and plans are subject to change at Anthropic’s discretion.
